# Manage Claude for Microsoft 365 from the Enterprise Admin Console
Source: https://claude.com/docs/office-agents/admin-console

Turn on sign-in for Claude for Excel, PowerPoint, Word, and Outlook from the Enterprise Admin Console, and manage the add-in's settings there.

If you manage Claude Desktop from the
[Enterprise Admin Console](/docs/third-party/claude-desktop/admin-console), you
can manage Claude for Microsoft 365 there too.

## How console settings reach the add-in

A member signs in from the add-in with their Claude account. The add-in
then gets its connection and its settings from the console. Prompts still
go to your gateway or cloud provider.

Your settings apply only to members who sign in to this organization.
Members can change the connection, so control access at your gateway or
provider.

For what the add-in sends to Anthropic, see
[What leaves the device](/docs/office-agents/data-storage#what-leaves-the-device).
For the features that members get, see the third-party platform column in
[Differences from signing in with a Claude account](/docs/office-agents/third-party-platforms#differences-from-signing-in-with-a-claude-account).

## Before you start

Ensure that:

* You're an Owner or Primary Owner of the organization.
* Your users are members of the organization.
* The Connection page under Desktop 3P is saved. Bedrock Mantle and
  custom Bedrock base URLs aren't supported.
* Your provider meets the add-in's
  [requirements](/docs/office-agents/third-party-platforms#requirements-by-connection-path).
* If you use a gateway, it accepts members' tokens as
  `Authorization: Bearer` and
  [allows CORS](/docs/office-agents/third-party-platforms#cors-requirements)
  from `https://pivot.claude.ai`, including the `authorization` header.
* Your network allows the
  [third-party platform domains](/docs/office-agents/third-party-platforms#third-party-platforms-3p),
  plus `claude.ai`, `assets-proxy.anthropic.com`, `api.anthropic.com`,
  `hcaptcha.com`, `*.hcaptcha.com`, and `challenges.cloudflare.com`. If you
  use single sign-on, it also allows `api.workos.com` and `sso.claude.com`.
* If you use
  [IP allowlisting](https://support.claude.com/en/articles/13200993-restrict-access-to-claude-with-ip-allowlisting)
  for Claude, the allowlist includes the public IP addresses that members
  connect from.
* If you use
  [tenant restrictions](https://support.claude.com/en/articles/13198485-enforce-network-level-access-control-with-tenant-restrictions),
  the allowed list includes this organization's ID. The ID is the "Value"
  under "Desktop sign-in" on the Connection page.
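
To test the gateway's CORS setup before rollout, you can send a preflight
request like the one a browser sends. This is a minimal sketch, not a full
check of the linked requirements. The function names, the `POST` method, the
`content-type` header, and accepting a `*` origin are assumptions.

```python
import urllib.error
import urllib.request

ORIGIN = "https://pivot.claude.ai"


def preflight_problems(status, headers):
    """Return the problems found in a CORS preflight response."""
    # HTTP header names are case-insensitive, so compare them in lowercase.
    h = {name.lower(): value for name, value in headers.items()}
    problems = []
    if not 200 <= status < 300:
        problems.append(f"status {status}")
    # Assumption: "*" is enough. It isn't for requests that send cookies.
    if h.get("access-control-allow-origin") not in (ORIGIN, "*"):
        problems.append("origin not allowed")
    allowed = {
        name.strip().lower()
        for name in h.get("access-control-allow-headers", "").split(",")
    }
    # Under the Fetch standard, a "*" wildcard doesn't cover Authorization.
    if "authorization" not in allowed:
        problems.append("authorization header not allowed")
    return problems


def send_preflight(url):
    """Send an OPTIONS preflight and return (status, headers)."""
    request = urllib.request.Request(
        url,
        method="OPTIONS",
        headers={
            "Origin": ORIGIN,
            "Access-Control-Request-Method": "POST",  # assumed method
            "Access-Control-Request-Headers": "authorization,content-type",
        },
    )
    try:
        with urllib.request.urlopen(request, timeout=10) as response:
            return response.status, dict(response.headers.items())
    except urllib.error.HTTPError as error:
        return error.code, dict(error.headers.items())
```

Call `preflight_problems(*send_preflight(url))` with your gateway's URL. An
empty list means that these three checks passed.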

If your add-in gets gateway or Foundry credentials from Microsoft Entra ID
or a bootstrap endpoint, members who sign in to this organization stop using
that setup.
[Set up Microsoft sign-in](#set-up-microsoft-sign-in-for-foundry-or-a-gateway)
first if you can. If you can't, or members use Excel, PowerPoint, or Word on
the web, keep that setup and leave sign-in off. With sign-in on, those members
may need a token or key that doesn't renew.

## Turn on sign-in

Sign-in from the add-in is off by default.

> [!WARNING]
>
> A member who selects "Log in" can also sign in with another paid Claude
> account or organization. This is true whether sign-in is on or off. With a
> personal plan, for example, the add-in sends prompts and document content
> to Anthropic, and your console settings don't apply.
>
> To block personal plans and organizations that you don't allow, set up
> [tenant restrictions](https://support.claude.com/en/articles/13198485-enforce-network-level-access-control-with-tenant-restrictions)
> and include [this organization's ID](#before-you-start) in the allowed list. Tenant
> restrictions need a proxy with TLS inspection, and they cover only traffic
> through that proxy. A member can still authorize the sign-in from a device
> or network that doesn't use the proxy, such as a phone or a home network.

**1. Open the Office Agents page**

On claude.ai, switch to the organization. Open Organization settings, then
Products, then Office Agents.

**2. Turn on the switch**

Turn on "Allow sign-in from the Claude add-in". If your provider is
Bedrock, also fill in "IAM role for the Microsoft 365 add-in". Select
"Save changes".

**3. Deploy the add-in**

Deploy the add-in from Microsoft AppSource for
[Excel, PowerPoint, and Word](/docs/office-agents/excel#deploy-to-your-organization)
or [Outlook](/docs/office-agents/outlook#deploy-to-your-organization).
Outlook also needs Microsoft Graph admin consent.

If you can't deploy from AppSource, use the manifest file for
[Excel](/docs/office-agents/excel#deploy-to-your-organization),
[PowerPoint](/docs/office-agents/powerpoint#deploy-with-a-custom-manifest),
[Word](/docs/office-agents/word#deploy-with-a-custom-manifest), or
[Outlook](/docs/office-agents/outlook#install-from-a-manifest-file).
Either way, replace any manifest made for a third-party platform,
because it can hide "Log in".

**4. Give members a credential**

Give members the credential for your provider:

* **Gateway**: a gateway token
* **Foundry**: a Foundry API key
* **Vertex AI**: a Google client ID and secret
* **Bedrock**: no credential

Members need no token or key where
[Microsoft sign-in](#set-up-microsoft-sign-in-for-foundry-or-a-gateway)
is set up and available.
The add-in can't use Claude Desktop's other sign-in methods or its helper script.

## Set up Microsoft sign-in for Foundry or a gateway

If your Connection page uses Microsoft Entra ID to sign in to Foundry or your
gateway, the add-in can connect with the work account that's signed in to
Office. It uses the Entra app on that page and renews the token itself. For
Foundry, the page must name the resource, tenant ID, and client ID.

This works only in Microsoft's commercial cloud. A gateway's issuer must be
`https://login.microsoftonline.com/<tenant ID>/v2.0`. A gateway that takes
an access token needs a scope for its own API. The scope must name the API by
a URI, such as `api://example.com/.default`, or by the client ID of the Entra
app on the Connection page, such as `<client ID>/.default`.
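
The issuer and scope rules can be sketched as a quick check. The function name,
its parameters, and the way it splits a scope into a resource and a permission
are assumptions, not the add-in's own validation.

```python
from urllib.parse import urlsplit


def gateway_signin_problems(issuer, tenant_id, client_id, scope=None):
    """Check the issuer and scope formats. Omit scope for an ID-token gateway."""
    problems = []
    expected = f"https://login.microsoftonline.com/{tenant_id}/v2.0"
    if issuer.lower() != expected.lower():
        problems.append("issuer")
    if scope is not None:
        # Assumption: a scope has the form "<resource>/<permission>".
        resource, _, permission = scope.rpartition("/")
        parts = urlsplit(resource)
        names_uri = bool(parts.scheme and parts.netloc)
        names_client = resource.lower() == client_id.lower()
        if not permission or not (names_uri or names_client):
            problems.append("scope")
    return problems
```

The sketch checks the format only. It can't tell whether a URI names your
gateway's own API.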

Use an access token for your gateway if you can. An ID token lasts about an
hour, and Office can keep returning it after it expires. The add-in waits up to
30 minutes for a new one. A member who opens the add-in or sends a message in
that time sees the connection form, and may not be able to connect until Office
issues a new token. The message isn't sent. If the member keeps the add-in open,
the message text is usually back in the message box after they connect.
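
To confirm that a rejected ID token has expired, you can read its `exp` claim.
This is a minimal sketch for diagnosis, assuming the token is a standard
three-part JWT. The function name is hypothetical.

```python
import base64
import json
import time


def seconds_until_expiry(token, now=None):
    """Return the seconds until the JWT's exp claim. Negative means expired.

    This doesn't verify the signature, so don't use it to accept a token.
    """
    payload = token.split(".")[1]  # header.payload.signature
    # JWTs drop base64url padding, so restore it before decoding.
    payload += "=" * (-len(payload) % 4)
    claims = json.loads(base64.urlsafe_b64decode(payload))
    current = time.time() if now is None else now
    return claims["exp"] - current
```

A token is a credential until it expires, so log the result and not the token.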

Microsoft sign-in is available only where Office itself signs in for the
add-in. Don't rely on it in Excel, PowerPoint, or Word on the web, or in
versions of Office that don't support nested app authentication. Where it isn't
available, members enter a gateway token or Foundry key in the form, and that
credential doesn't renew. If your gateway or Foundry resource takes only
Microsoft Entra tokens, those members have no lasting way to connect.

> [!WARNING]
>
> Another Claude organization that a member authorizes can request the member's
> tokens from any of your Entra apps that has the redirect URI below, and send
> them to its own address. That covers ID tokens, and access tokens for
> Azure AI or other APIs that the app has consent for. The tenant restrictions
> in [Turn on sign-in](#turn-on-sign-in) limit this only for traffic through your
> proxy.

**1. Restrict sideloading**

A sideloaded manifest can request tokens from an app that has the redirect
URI in the next step. These settings limit sideloading, but may not block
every way to do it:

* **Excel, PowerPoint, and Word**: after you deploy the add-in,
  [turn off Office Store access](https://learn.microsoft.com/en-us/microsoft-365/admin/manage/manage-addins-in-the-admin-center),
  then check that members still see the add-in.
* **Outlook**: remove the
  [My Custom Apps role](https://learn.microsoft.com/en-us/exchange/clients-and-mobile-in-exchange-online/add-ins-for-outlook/specify-who-can-install-and-manage-add-ins).

**2. Add the redirect URI**

In the Entra app registration, add a Single-page application platform with
the redirect URI `brk-multihub://pivot.claude.ai`.

If the app also has `https://pivot.claude.ai/msal-redirect.html`, remove
it unless sign-in for a manifest or for Bedrock uses this app in Office on the
web. The Microsoft sign-in described here doesn't need it.
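
If you script app registrations, this sketch builds a request body for the
`spa.redirectUris` property of a Microsoft Graph `application`. It assumes that
both URIs belong to the Single-page application platform. The function and
parameter names are hypothetical.

```python
import json

BROKER_URI = "brk-multihub://pivot.claude.ai"
WEB_URI = "https://pivot.claude.ai/msal-redirect.html"


def spa_patch_body(current_uris, web_signin_uses_app):
    """Return JSON that adds BROKER_URI and drops WEB_URI when it's unused."""
    # Assumption: current_uris is the app's present spa.redirectUris list.
    uris = [uri for uri in current_uris if web_signin_uses_app or uri != WEB_URI]
    if BROKER_URI not in uris:
        uris.append(BROKER_URI)
    return json.dumps({"spa": {"redirectUris": uris}})
```

The sketch starts from the current list so that the update keeps the app's
other redirect URIs.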

**3. Grant consent and access**

Grant admin consent for the app's permissions. A gateway that takes an ID
token needs the Microsoft Graph delegated permissions `openid`, `profile`,
`email`, and `User.Read`. For Foundry, the app needs the Azure Cognitive
Services delegated permission `user_impersonation`, and members need the
Cognitive Services User role on the resource.
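
A minimal sketch of comparing these permissions with what the app has consent
for. The path labels, the function name, and the `(API, permission)` pair format
are assumptions.

```python
# Hypothetical labels for the two connection paths.
REQUIRED = {
    "gateway-id-token": {
        ("Microsoft Graph", "openid"),
        ("Microsoft Graph", "profile"),
        ("Microsoft Graph", "email"),
        ("Microsoft Graph", "User.Read"),
    },
    "foundry": {("Azure Cognitive Services", "user_impersonation")},
}


def missing_permissions(path, granted):
    """Return the required (API, permission) pairs that aren't in granted."""
    return sorted(REQUIRED[path] - set(granted))
```

The Cognitive Services User role is an Azure role assignment on the resource,
not an app permission, so check it separately.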

If Microsoft sign-in is available but the add-in can't sign in or renew the
token by itself, it shows "Use your Microsoft account" above the connection
form.

## Sign in as a member

Send members these steps. Replace `<organization name>` with the
organization's name as shown on claude.ai. In step 4, keep only the line for
your provider.

A member whose add-in is already connected must log out first. Logging out
[deletes their saved Outlook conversations and writing style](/docs/office-agents/data-storage#outlook-data-deleted-when-a-sign-in-ends).

You can start from this text:

```text
Please sign in to <organization name> from the Claude add-in in Excel, PowerPoint, Word, or Outlook.

1. Open the add-in. If it's already connected, select "Logout" from the "More options" menu, then "Sign out" if asked. Logging out permanently deletes your saved Outlook conversations, writing style, and what Claude has learned about your writing.
2. Select "Log in". The add-in shows a code, and a browser page opens. If no page opens, select "Continue in browser".
   - If the page asks you to sign in to Claude, use your work email.
   - If the page shows the add-in's code, select "Connect". If the code differs, close the page and tell your admin.
   - If the page asks for a code, enter the one from the add-in and select "Connect".
   - If the page then asks for an organization, pick <organization name>. It shows "Enterprise 3P" under its name.
3. Check that the page shows "Authorizing for" with <organization name>. Only then select "Authorize".
   - If it shows something else, select "Switch organization", pick <organization name>, and select "Authorize".
   - If you can't switch to it, select "Decline" and log out of claude.ai in that browser. Then repeat step 2 and sign in with your work Claude account.
4. Return to the add-in.
   - Gateway: enter the token from your admin and select "Continue".
   - Foundry: enter the API key from your admin and select "Continue".
   - Vertex AI: enter the client ID and secret from your admin and select "Continue". A Google sign-in page opens in your browser. Sign in with your work Google account. Then select "Copy sign-in code". Paste the code into the add-in.
   - Bedrock: enter nothing. The add-in uses your Microsoft work account.
5. If another Office app asks you to log in, repeat steps 2 to 4 in that app.

If you see an error message, send a screenshot to your admin.
```
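
If you prepare this message for more than one organization, a short script can
make both edits. This sketch assumes that you pass the text above as `template`
and that each provider line keeps its `- Provider:` prefix. The function name is
hypothetical.

```python
PROVIDERS = ("Gateway", "Foundry", "Vertex AI", "Bedrock")


def member_message(template, organization, provider):
    """Fill in the organization name and keep one provider line in step 4."""
    if provider not in PROVIDERS:
        raise ValueError(f"unknown provider: {provider}")
    # Assumption: provider lines start with "- <provider>:" after indentation.
    dropped = tuple(f"- {name}:" for name in PROVIDERS if name != provider)
    kept = [
        line
        for line in template.splitlines()
        if not line.strip().startswith(dropped)
    ]
    return "\n".join(kept).replace("<organization name>", organization)
```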

If you set up
[Microsoft sign-in](#set-up-microsoft-sign-in-for-foundry-or-a-gateway), use
this text for step 4:

```text
4. Return to the add-in. If it doesn't connect by itself, select "Use your Microsoft account". If that button isn't shown or doesn't connect you, enter the token or key from your admin and select "Continue".
```

## Change settings or turn off sign-in

The Office Agents page controls Office apps, features, document access
policies, and skills.

The add-in also uses the console's model list, OpenTelemetry collector, and
[some MCP servers](#check-which-mcp-servers-the-add-in-uses). The
[collector](/docs/office-agents/opentelemetry#endpoint-requirements) and the
servers must allow CORS too.

* **When changes take effect**: a change usually reaches an add-in that's
  online within about 10 minutes. If it doesn't, ask the member to restart
  the Office app.
* **Skill limits**: list up to 200 skills under "Skill bundles". The add-in's
  [limits on skill downloads](/docs/office-agents/third-party-platforms#skill-limits-for-a-bootstrap-endpoint)
  apply too.
* **Skill URLs**: the console refuses a pre-signed Amazon S3 URL, because that
  URL holds an AWS access key ID. To serve a skill file from S3, use a URL
  with no key ID in it, such as an Amazon CloudFront URL.
* **Configuration size**: the console stores at most 256 KiB for your whole
  configuration, including Claude Desktop settings and permission policies.
  Long skill URLs and descriptions can reach this limit before you list 200
  skills. Whichever setting you change, a save that goes over the limit fails
  with "The configuration as a whole: Must be at most 256 KiB as JSON." To
  save, shorten skill URLs or descriptions, or remove skills.
* **After you change the connection**: ask members to select "Logout" and
  sign in again. Logging out
  [deletes their saved Outlook conversations and writing style](/docs/office-agents/data-storage#outlook-data-deleted-when-a-sign-in-ends).
  A new gateway address or header applies without logging out if their
  token still works.
* **To turn off sign-in**: turn off the switch and select "Save changes".
  Members then see "Claude isn't available for your organization here".
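
The skill and size limits above can be estimated before you save. This is a
rough sketch. It assumes that you keep a local copy of the configuration as a
dictionary.
The function names are hypothetical, and the console's URL check may differ.

```python
import json
from urllib.parse import parse_qs, urlsplit

MAX_SKILLS = 200
MAX_CONFIG_BYTES = 256 * 1024  # 256 KiB


def is_presigned_s3(url):
    """Detect the query parameters that carry an AWS access key ID."""
    keys = {key.lower() for key in parse_qs(urlsplit(url).query)}
    # Signature Version 4 uses X-Amz-Credential. Version 2 uses AWSAccessKeyId.
    return bool(keys & {"x-amz-credential", "awsaccesskeyid"})


def config_problems(config, skill_urls):
    """Return the limits that the configuration appears to break."""
    problems = []
    if len(skill_urls) > MAX_SKILLS:
        problems.append("too many skills")
    problems += [f"pre-signed URL: {u}" for u in skill_urls if is_presigned_s3(u)]
    # The limit is 256 KiB as JSON.
    text = json.dumps(config)
    if len(text.encode()) > MAX_CONFIG_BYTES:
        problems.append("configuration too large")
    return problems
```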

## Check which MCP servers the add-in uses

The add-in uses a server from "Managed MCP servers", on the Connectors page
under Desktop 3P, only if its settings match this table. The add-in can't
apply tool rules, so any rule, even one set to "allow", removes the whole
server from the add-in.

| Setting | What the add-in needs |
| - | - |
| "Transport" | "Streamable HTTP", or "SSE (legacy)" if the server also accepts Streamable HTTP |
| "URL" and "Headers" | No placeholder in double braces, such as `{{name}}` |
| "Tool policy" | No rules |
| "Headers helper script" | Empty |
| "OAuth" | "None" or "Auto-register (dynamic client registration)" |

The add-in also doesn't use the built-in "Microsoft 365", "Web search", and
"GitHub" servers.

Members don't see a server that the add-in doesn't use, and neither the add-in
nor the console says why. If the add-in can use no server, the
["Connectors" menu](/docs/office-agents/connectors-and-skills#connectors) is missing
or says "No connectors available".
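
To find the cause yourself, you can run a server's settings through the rules
in the table. This is a minimal sketch, not the add-in's logic. The `Server`
fields and the reason labels are hypothetical, and it assumes that a built-in
server can be recognized by its name.

```python
import re
from dataclasses import dataclass, field

BUILT_IN = {"Microsoft 365", "Web search", "GitHub"}
OAUTH_OK = {"None", "Auto-register (dynamic client registration)"}
PLACEHOLDER = re.compile(r"\{\{.*?\}\}")  # matches text such as {{name}}


@dataclass
class Server:
    """Hypothetical copy of one entry under "Managed MCP servers"."""
    name: str
    url: str
    transport: str = "Streamable HTTP"
    accepts_streamable_http: bool = False  # used only for "SSE (legacy)"
    headers: dict = field(default_factory=dict)
    tool_rules: dict = field(default_factory=dict)
    helper_script: str = ""
    oauth: str = "None"


def exclusion_reasons(server):
    """Return the settings that would keep the server out of the add-in."""
    reasons = []
    if server.name in BUILT_IN:  # assumption: matched by name
        reasons.append("built-in")
    sse_ok = server.transport == "SSE (legacy)" and server.accepts_streamable_http
    if server.transport != "Streamable HTTP" and not sse_ok:
        reasons.append("transport")
    texts = [server.url, *server.headers.keys(), *server.headers.values()]
    if any(PLACEHOLDER.search(text) for text in texts):
        reasons.append("placeholder")
    if server.tool_rules:  # any rule counts, including "allow"
        reasons.append("tool policy")
    if server.helper_script:
        reasons.append("helper script")
    if server.oauth not in OAUTH_OK:
        reasons.append("oauth")
    return reasons
```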

Where you set a tool rule decides who loses the server in the add-in:

* **In the server's "Tool policy"**: all members lose it. A group's
  [permission policy](/docs/third-party/claude-desktop/admin-console#per-group-permission-policies)
  can't clear the rule.
* **In a group's permission policy**: every member of that group loses it,
  even if another of their groups selects the server without a rule.
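
The two cases can be sketched as one check for a single server. The function
name and the dictionary shapes are assumptions.

```python
def loses_server(server_rules, group_rules, member_groups):
    """Return True if a tool rule removes the server from this member's add-in.

    server_rules: the server's "Tool policy", as {tool: value} (assumed shape).
    group_rules: each group's rules for this server, as {group: {tool: value}}.
    """
    if server_rules:  # applies to all members, and no group can clear it
        return True
    # A rule in any one of the member's groups is enough.
    return any(group_rules.get(group) for group in member_groups)
```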

> [!WARNING]
>
> Claude Desktop uses the same tool rules. If you remove a rule to bring a
> server back to the add-in, a tool set to "blocked" can run in both Claude
> Desktop and the add-in. To keep a tool blocked, keep the rule. The server then
> stays out of the add-in.
>
> Without a rule, the member's approval is the add-in's only check on a tool.
> The add-in asks before each call, unless the member selects the "Always allow"
> button for that server, such as "Always allow FactSet tools". That choice
> covers all of the server's tools.

A server that the add-in uses connects in one of two ways:

* **"None" with at least one entry under "Headers"**: the add-in sends those
  headers and connects with no sign-in. A server that needs no sign-in still
  needs one entry, such as `X-Tenant-ID`.
* **"Auto-register (dynamic client registration)", or "None" with no
  "Headers"**: each member selects "Connect" in the "Connectors" menu and signs
  in with OAuth. The authorization server must support dynamic client
  registration.
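
The choice between the two can be sketched as follows. The function name and
the returned labels are hypothetical.

```python
NO_OAUTH = "None"
AUTO_REGISTER = "Auto-register (dynamic client registration)"


def connection_mode(oauth, headers):
    """Return a hypothetical label for how the add-in would connect."""
    if oauth == NO_OAUTH and headers:
        return "headers"  # sends the headers, with no sign-in
    if oauth in (NO_OAUTH, AUTO_REGISTER):
        return "oauth"  # each member selects "Connect" and signs in
    return "unused"  # any other "OAuth" value keeps the server out
```

"None" with no headers returns `oauth`, which is why a server that needs no
sign-in still needs one header entry.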

Use OAuth sign-in for a server that needs a credential. With sign-in through
the console, the add-in has no supported way to send a fixed key or token. The
console refuses a header that looks like a credential, such as `Authorization`
or `X-API-Key`. It suggests a headers helper script, but setting one removes the
server from the add-in.

If a server shows "Connection failed" in the "Connectors" menu, or a member
sees an error after selecting "Connect", check that the server meets the
[CORS requirements for connectors](/docs/office-agents/third-party-platforms#cors-requirements-for-connectors).
Where those requirements say `headers`, use the names under "Headers". With
OAuth sign-in, the authorization server must meet them too, and both servers
must meet the
[OAuth sign-in requirements](/docs/office-agents/third-party-platforms#oauth-sign-in-requirements).

## Withhold an MCP server

You can withhold a server from both the add-in and Claude Desktop in two ways:

* **From everyone**: remove it in the console.
* **From a group**: in that group's
  [permission policy](/docs/third-party/claude-desktop/admin-console#per-group-permission-policies),
  set a server list that omits the server. A member keeps the server if
  they're also in a group whose policy selects it, unless
  [a tool rule](#check-which-mcp-servers-the-add-in-uses) removes it from the
  add-in.
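
A minimal sketch of how these rules combine for one member's add-in. It assumes
that each of the member's groups has a server list and that the server has no
rule in its own "Tool policy". The function name and policy fields are
hypothetical.

```python
def member_has_server(server, configured, policies):
    """Return True if the member would keep the server in the add-in.

    configured: the server names in the console.
    policies: one dict per group of the member, with hypothetical fields
        "servers" (selected names) and "ruled" (names with a tool rule).
    """
    if server not in configured:  # removed from everyone
        return False
    if any(server in policy["ruled"] for policy in policies):
        return False  # a tool rule in any group removes it
    # Assumption: every group has a server list. One selection is enough.
    return any(server in policy["servers"] for policy in policies)
```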

The add-in ignores a server's "Default state". A server set to "Off" works
like any other, and members can switch it off in the
["Connectors" menu](/docs/office-agents/connectors-and-skills#connectors).

No console setting removes the "Always allow" button, such as "Always allow
FactSet tools", from a connector's approval card in the add-in. A tool policy
doesn't remove it either: the add-in doesn't connect to a server that has any
tool policy rule in the console, whatever the rule's value. To keep a server's
tools from members, withhold the server.

## Troubleshoot member sign-in

If a member can't finish signing in, ask them for a screenshot and find what
it shows in this table. After you fix the problem, ask the member to select
"Try again" or to sign in again.

| The member sees | What it means | What to do |
| - | - | - |
| In the browser, "Authorizing for" with another organization's name, or "Signed in as" in its place | The browser is signed in to another Claude organization or to a personal account. | Ask the member to follow step 3 under [Sign in as a member](#sign-in-as-a-member), or to start again from step 1 if they already selected "Authorize". If they can't switch to your organization, [invite or provision](/docs/third-party/claude-desktop/admin-console#connect-your-identity-provider) their work account. |
| In the browser, "We couldn't verify your browser" | The browser check on claude.ai couldn't finish. | Allow `hcaptcha.com` and `*.hcaptcha.com` on your network. |
| In the add-in, "Claude isn't available for your organization here" | The member can't use add-in sign-in in the organization that they chose. | Check that the Connection page under Desktop 3P is saved and that "Allow sign-in from the Claude add-in" is on under Office Agents. Check that the member is still in the organization. If they chose another of your organizations, ask them to select "Sign out" and sign in again. |
| In the add-in, "Couldn't load your organization's settings" | The add-in couldn't get your settings from `api.anthropic.com`. | If "Try again" fails, check that your network allows `api.anthropic.com`. If you use an IP allowlist, check that it includes the address that the member connects from. If you use tenant restrictions, check that they list [this organization's ID](#before-you-start). |
| In the add-in, "This add-in can't use your organization's Bedrock base URL" or "This add-in can't use your organization's inference provider" | The first message means that the connection has a custom Bedrock base URL. The second means that it uses Bedrock Mantle. The add-in supports neither. | Either change the connection on the Connection page, which also changes it for Claude Desktop, or turn off "Allow sign-in from the Claude add-in" under Office Agents. If you turn it off, [deploy the add-in with its own connection](/docs/office-agents/third-party-platforms#deploy-the-add-in-for-your-organization) and ask members to select "Sign out". |
| In the add-in, "Connection failed" | The add-in has your settings but can't connect to your provider. | Ask the member to select "Copy error details" and send you the text. Find the error under [Troubleshooting for third-party platforms](/docs/office-agents/third-party-platforms#troubleshooting). For a gateway, also check [CORS](/docs/office-agents/third-party-platforms#cors-requirements). To enter another credential, the member selects "Go back". |
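
For the network errors in this table, you can probe the hosts from
[Before you start](#before-you-start) on the member's device. This is a rough
sketch with hypothetical function names. It assumes that Python uses the same
proxy and trusts the same certificates as Office. It omits `*.hcaptcha.com`,
because a wildcard isn't a single host, and the third-party platform domains.

```python
import urllib.error
import urllib.request

BASE_HOSTS = [
    "claude.ai",
    "assets-proxy.anthropic.com",
    "api.anthropic.com",
    "hcaptcha.com",
    "challenges.cloudflare.com",
]
SSO_HOSTS = ["api.workos.com", "sso.claude.com"]


def hosts_to_check(uses_sso):
    """Return the hosts to probe, with the single sign-on hosts if needed."""
    return BASE_HOSTS + (SSO_HOSTS if uses_sso else [])


def probe(host):
    """Return the HTTP status code, or the error text if no response came."""
    # Assumption: Python's proxy settings match the ones that Office uses.
    request = urllib.request.Request(f"https://{host}/", method="HEAD")
    try:
        with urllib.request.urlopen(request, timeout=10) as response:
            return response.status
    except urllib.error.HTTPError as error:
        return error.code  # something answered, possibly your proxy
    except OSError as error:  # DNS, TLS, timeout, or connection failure
        return str(error)
```

Call `probe(host)` for each entry in `hosts_to_check(True)`. A status code shows
only that something answered. With TLS inspection, a `403` can come from your
proxy, so check the proxy's logs.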