# Connectors and Skills
Source: https://claude.com/docs/office-agents/connectors-and-skills

Extend Claude for Excel, PowerPoint, Word, and Outlook with external context and reusable task recipes.

Connectors and Skills work the same way across Claude for Excel,
PowerPoint, Word, and Outlook. You enable both in your Claude settings.

> [!NOTE]
>
> This page describes how Connectors and Skills work when you sign in
> directly with your Claude account. When you connect through a
> third-party platform such as Amazon Bedrock, Google Cloud Vertex AI,
> Microsoft Foundry, or an LLM gateway, your connectors are the MCP
> servers your admin configures. Skills from your Claude settings aren't
> available there, but you can still use built-in Skills, Skills your
> admin provides, and Skills you upload. See the feature comparison in
> [Use Claude for M365 with third-party platforms](/docs/office-agents/third-party-platforms)
> for the current status by connection mode.
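
The third-party rule in the note depends only on where a Skill comes
from. Here is a minimal sketch of that rule, assuming hypothetical names
(`SkillSource`, `available_on_third_party`) that aren't part of any
Claude API.

```python
from enum import Enum


class SkillSource(Enum):
    """Hypothetical labels for the four Skill sources named in the note."""

    CLAUDE_SETTINGS = "claude_settings"
    BUILT_IN = "built_in"
    ADMIN_PROVIDED = "admin_provided"
    USER_UPLOADED = "user_uploaded"


def available_on_third_party(source: SkillSource) -> bool:
    """Hypothetical helper: only Skills from Claude settings are unavailable."""
    return source is not SkillSource.CLAUDE_SETTINGS


# Print each source next to its availability on a third-party platform.
for source in SkillSource:
    print(source.value, available_on_third_party(source))
```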

## Connectors

Connect external tools to give Claude context beyond what's in the file
or email you have open. In any Claude for M365 add-in, click the **+**
button below the chat input and select **Connectors** to see available
options.

Common connectors used with Claude for M365 include S&P Global, LSEG, and
Daloopa for financial data. You can also use any custom connectors your
organization has enabled.

> [!WARNING]
>
> Custom connectors can introduce security risks. Before enabling one,
> review [Get started with custom connectors using remote MCP](https://support.claude.com/en/articles/11175166-get-started-with-custom-connectors-using-remote-mcp)
> for guidance on what to consider.
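
A custom connector is a remote MCP server, and MCP messages use JSON-RPC
2.0. The rough sketch below shows how such a server might answer the
`tools/list` and `tools/call` methods. The `lookup_ticker` tool, its
sample data, and the `handle` function are hypothetical, and the sketch
omits the transport, authentication, and input
validation that a real server needs.

```python
import json

# Hypothetical tool definition, advertised in response to tools/list.
TOOLS = [
    {
        "name": "lookup_ticker",
        "description": "Return the ticker symbol for a company name.",
        "inputSchema": {
            "type": "object",
            "properties": {"company": {"type": "string"}},
            "required": ["company"],
        },
    }
]

# Hypothetical placeholder data, not real market data.
TICKERS = {"Example Corp": "EXMP"}


def handle(raw: str) -> str:
    """Hypothetical handler: turn one JSON-RPC request into a response."""
    request = json.loads(raw)
    reply = {"jsonrpc": "2.0", "id": request["id"]}
    method = request["method"]

    if method == "tools/list":
        reply["result"] = {"tools": TOOLS}
    elif method == "tools/call":
        params = request["params"]
        if params["name"] == "lookup_ticker":
            company = params["arguments"]["company"]
            text = TICKERS.get(company, "No match found")
            reply["result"] = {"content": [{"type": "text", "text": text}]}
        else:
            # -32602 is the JSON-RPC code for invalid params.
            reply["error"] = {"code": -32602, "message": "Unknown tool"}
    else:
        # -32601 is the JSON-RPC code for an unknown method.
        reply["error"] = {"code": -32601, "message": "Method not found"}
    return json.dumps(reply)


# Usage: ask the server which tools it exposes.
print(handle(json.dumps({"jsonrpc": "2.0", "id": 1, "method": "tools/list"})))
```

The `tools/list` response describes what a connector exposes, so it's one
reasonable place to start when you review a custom connector.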

## Skills

Skills you've enabled in your Claude settings are available in all
Claude for M365 add-ins. Claude applies relevant Skills automatically
based on what you're doing.

You can also invoke a Skill directly: type `/` in the sidebar to see
Skills available for the app you're in, then select one, such as
`/deck-check` in PowerPoint. Skills that aren't relevant to the current
app are excluded from this list.
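
You can think of the `/` list as your available Skills filtered by the
current app. This is a minimal sketch of that idea, not how the add-ins
decide relevance. It assumes each Skill carries a set of relevant apps;
the `Skill` class, `slash_menu` function, and every command except
`/deck-check` are hypothetical.

```python
from dataclasses import dataclass


@dataclass(frozen=True)
class Skill:
    """Hypothetical record: a slash command and the apps it applies to."""

    command: str
    apps: frozenset


# Assumption: the app sets below are illustrative, and only /deck-check
# is a command named on this page.
SKILLS = [
    Skill("/deck-check", frozenset({"powerpoint"})),
    Skill("/example-formula-audit", frozenset({"excel"})),
    Skill("/example-tone-check", frozenset({"word", "outlook", "powerpoint"})),
]


def slash_menu(skills, app):
    """Hypothetical helper: list commands relevant to the current app."""
    return [skill.command for skill in skills if app in skill.apps]


print(slash_menu(SKILLS, "powerpoint"))  # ['/deck-check', '/example-tone-check']
print(slash_menu(SKILLS, "excel"))  # ['/example-formula-audit']
```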

See [Use Skills in Claude](https://support.claude.com/en/articles/12512180-use-skills-in-claude)
for details on enabling and managing Skills.

## Related

See the per-app guides for setup and feature details.

* [Use Claude for Excel](/docs/office-agents/excel)
* [Use Claude for PowerPoint](/docs/office-agents/powerpoint)
* [Use Claude for Word](/docs/office-agents/word)
* [Use Claude for Outlook](/docs/office-agents/outlook)