# Data storage and retention
Source: https://claude.com/docs/office-agents/data-storage

Where Claude for M365 stores chat history, skills, and credentials on each user's device, why reinstalling or switching add-ins keeps that data, how long it is kept, and why the add-in asks users to sign in again.

Claude for M365 stores chat history, uploaded skills, connector registrations,
and sign-in credentials on each user's own device, in the browser storage of
the webview that Office provides. Anthropic does not back up this data, and
nothing syncs between devices or browsers, except a skill that a user saves to
their Claude account. Some of it still leaves the device while the add-in is in
use, as [What leaves the device](#what-leaves-the-device) describes.

A device that is rebuilt, reimaged, or handed to someone else loses this data
unless you export it first.

## Every Claude for M365 add-in shares one store

Users run more than one Claude for M365 add-in over time: the per-app store
listings, an enterprise sideload, or a custom manifest that points the add-in at
your own cloud. All of them are served from `https://pivot.claude.ai`, and
browser storage is keyed to that address. They therefore read and write the same
store on a given device.

![Separate Claude for M365 add-in installs, each with its own add-in ID, all served from pivot.claude.ai and sharing one store that holds the add-in's IndexedDB databases and local storage](https://mintcdn.com/claude-ai/Me8WDdsGcDilWlCG/images/office-agents/data-storage/storage-shared.png?fit=max\&auto=format\&n=Me8WDdsGcDilWlCG\&q=85\&s=afd83bb143c53d579782a7b3a81b06ce)

The reason is the standard web rule for browser storage. Office reads the
manifest, finds the `<SourceLocation>` URL, and opens it in an embedded browser.
From that point the browser behaves as any browser does: it assigns storage by
the page's address, meaning its scheme, host, and port, also called its origin.
The add-in's ID, version, and display name never enter the lookup, so a manifest
is closer to a bookmark than to a container. Deleting a bookmark does not delete
the site's cookies.

Two consequences follow:

* A query string is not part of that address. A third-party manifest is built
  for one organization and carries that organization's configuration in a query
  string, so no two are alike. All of them still land in the same store as every
  other install.
* Changing the address does create a new, empty store. Serving the add-in from a
  different host, a different port, or over `http` instead of `https` gives it
  somewhere else to read and write. The previous store still exists, but nothing
  reads it.
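
Both consequences can be checked with a minimal sketch that reduces a URL to
its scheme, host, and port. The function name `storage_address` and the
`?org=example` query string are hypothetical, and the sketch only models the
lookup that the browser performs.

```python
from urllib.parse import urlsplit

DEFAULT_PORTS = {"http": 80, "https": 443}


def storage_address(url: str) -> tuple:
    """Hypothetical helper: return the (scheme, host, port) storage key."""
    parts = urlsplit(url)
    # The path and query string are ignored; a missing port uses the default.
    port = parts.port or DEFAULT_PORTS[parts.scheme]
    return (parts.scheme, parts.hostname, port)


store_listing = storage_address("https://pivot.claude.ai/")
# Assumption: this query string is made up for illustration.
custom_manifest = storage_address("https://pivot.claude.ai/?org=example")
plain_http = storage_address("http://pivot.claude.ai/")

print(store_listing == custom_manifest)  # True: same store
print(store_listing == plain_http)  # False: a new, empty store
```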

The table below gives the result of each change that users and administrators
make in practice.

| Change | Result |
| - | - |
| Uninstall and reinstall the same add-in | Data intact |
| Move to a different store listing, or to one published with a new ID | Data intact. A new listing means a new add-in ID, not new storage |
| Move from a sideloaded manifest to a store listing, or the reverse | Data intact |
| Swap the standard manifest for the custom third-party manifest, or the reverse | Storage intact, but the history list changes, because the connection mode change is an identity change. See [what chat history is keyed to](#what-chat-history-is-keyed-to) |
| Run a store install and a sideloaded manifest at the same time | Shared storage. Two entries in Office, one history. Remove one to avoid confusion |
| Bump the manifest version, or issue a new ID to clear an Admin Center cache | Data intact |
| Serve the add-in from a different host or port, or over `http` | A new empty store |
| Rebuild, reimage, or wipe the profile on the device | Data destroyed. Export first |

## What Claude for M365 stores

The table below lists the add-in's IndexedDB databases and its local storage,
all inside the signed-in user's operating system profile, with what each one
holds and what it is scoped to.

| Store | Contents | Scoped to |
| - | - | - |
| `claude-chat-history` | Conversation transcripts with their titles and timestamps, and some files in full. A transcript includes the document, email, and calendar content that Claude read. The add-in keeps images, PDFs, `.pptx` files, and `.potx` files that a user attaches, and every file that a user attaches to the chat in Outlook, in a third-party platform deployment, or while code execution is off. It also keeps any other file that Claude downloads to the device to work with, the files of skills a conversation used, and files returned by connectors, as well as data that Claude saves while it works. These files and data can include document content and, in Outlook, email and calendar data from Microsoft Graph. Each saved conversation also keeps the name, type, and size of every attached file and, in Excel, Word, and PowerPoint, the document's file path or URL | One user, one organization, one Office app. See [What chat history is keyed to](#what-chat-history-is-keyed-to) |
| `claude-chat-history-second` | The same as `claude-chat-history`. The add-in uses it on a device where the browser couldn't create that database. Both can then hold conversations | The same as `claude-chat-history` |
| `claude-local-skills` | Skills the user uploaded, including any templates bundled with them, and skills Claude drafted that the user saved locally | The device profile, not the individual user |
| `claude-mcp-gateways` | Client registrations, and access and refresh tokens, for connectors the user has authorized. An entry made while signed in to an organization that [manages the add-in from the Enterprise Admin Console](/docs/office-agents/admin-console) also holds the IDs of that organization and of the user's account | The connector's address, not the individual user. An entry that holds organization and account IDs is also scoped to that organization and account |
| `claude-mail-style` | Claude for Outlook only: learned writing style, draft preferences, and scratchpad | One user |
| `claude-memory` | Only with a Claude account sign-in, and only when memory is on: notes that Claude saves so it can use them in later conversations, such as the user's role, their feedback on Claude's work, and details of their projects. A note can include content from a document Claude read. Each note holds its file name, its text, the user's ID, and the time it was last changed | One user |
| `claude-office-inflight` | Crash-detection records, one for each add-in pane that is running a tool call. A record holds a random ID for the pane, the conversation's ID, the Office app and its version, the start time, the tool's name, the identifier of the add-in build that started the call, whether an extra protection for the scripts Claude runs was turned on for the pane, and, in Excel, Word, and PowerPoint, the document's file path or URL if it had one when the add-in opened. In place of the name of a connector's tool, or of a tool that the add-in does not have, it holds a fixed label, and it notes that the name was checked. [What the add-in reports when a tool call never finishes](#what-the-add-in-reports-when-a-tool-call-never-finishes) describes what the add-in sends from a record that it finds later. [Data retention](#data-retention) describes when each record is deleted | The device profile, not the individual user |
| `claude-office-snipped-results` | Current versions of the add-in store only the time of the last sign-out or account switch here, and no conversation content. They keep the parts of a conversation that were moved out of Claude's working context in memory and, for a saved conversation, with that conversation. Earlier versions also kept those parts here, and those parts can include document content. [Data retention](#data-retention) describes when content left by earlier versions is deleted | The device profile, not the individual user |
| Local storage | Settings, onboarding and terms flags, the active sign-in profile, a per-installation identifier and a one-way hash of the user's Entra ID object ID, either of which [chat history can be keyed to](#what-chat-history-is-keyed-to), and file identifiers for two markers: a file where the user started a new chat, kept until a message is sent or a saved conversation is opened there, and a file whose last conversation the pane is reopening, kept until it shows. In Word, while the add-in has Track Changes turned on to apply a batch of suggestions, also a copy of the identifier that it writes into the document as `claude.trackingSwitchedOn`, with the start time and the document's file path or URL if it has one. A copy that outlasts the batch stays, with no time limit, until the pane opens in a document that holds the same identifier or a later such batch replaces it. Where sensitivity label checks are on for your organization, also the IDs of the Microsoft Entra tenants linked to it, the IDs of the labels it blocks, and when the add-in last checked them. Versions of the add-in from early December 2026 also saved, in the settings, the ID of the Claude account and a one-way hash of the Entra ID object ID last seen on the device. Current versions do not use or update either, and both stay with the settings, after sign-out too | The browser profile |

Conversations, memory notes, and the Outlook writing style guide are scoped to
the individual user. Uploaded skills, connector registrations, crash-detection
records, and conversation parts that earlier versions of the add-in moved out
of Claude's working context are scoped to the storage location instead, so
anyone who reaches the same store shares them. The exception is a connector
registration that holds organization and account IDs: the add-in uses it only
while that account is signed in to that organization. The Windows and macOS
sections below describe what splits a store on each platform.

Different people reach the same store only when they share a single operating
system account. That arrangement already shares the browser profile, saved
sessions, and local files between them, so the guidance is the same as for any
browser-based tool: give each person their own operating system account.
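
The scoping rule for connector registrations can be sketched as a single check.
The type, field names, IDs, and connector address here are hypothetical and do
not reflect the layout of `claude-mcp-gateways`.

```python
from dataclasses import dataclass
from typing import Optional


@dataclass(frozen=True)
class ConnectorEntry:
    """Hypothetical shape of one connector registration."""

    address: str
    org_id: Optional[str] = None
    account_id: Optional[str] = None


def usable_by(entry: ConnectorEntry, org_id: str, account_id: str) -> bool:
    """Return whether a session in the same store may use this entry."""
    if entry.org_id is None and entry.account_id is None:
        # No IDs: anyone who reaches the same store shares the entry.
        return True
    # IDs present: only that account, signed in to that organization.
    return (entry.org_id, entry.account_id) == (org_id, account_id)


# Assumption: the address and IDs are made up for illustration.
shared = ConnectorEntry("https://connector.example.com")
scoped = ConnectorEntry("https://connector.example.com", "org-1", "alice")

print(usable_by(shared, "org-1", "bob"))  # True
print(usable_by(scoped, "org-1", "bob"))  # False
```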

Apart from the edits a user asks Claude to make, Claude for M365 writes up to
two values into the Office document itself, as add-in settings, when it is used
in Excel, PowerPoint, or Word. The first, `claude.fileId`, written when the
task pane opens, is a random identifier that lets the add-in recognize the file
after a rename or a Save As, and reopen the user's most recent conversation in
that file when the pane next opens in it. A copy made with Save As keeps the
same identifier, so in a copy, or in the same file under another name or folder,
the pane offers the earlier conversation rather than reopening it. The second,
`Office.AutoShowTaskpaneWithDocument`, asks Office to open the Claude task pane
when the document opens. [Microsoft supports automatic opening](https://learn.microsoft.com/office/dev/add-ins/develop/automatically-open-a-task-pane-with-a-document)
only for add-ins that are centrally deployed or sideloaded, and only for people
who already have that add-in.
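
A minimal sketch of how `claude.fileId` separates reopening from offering a
conversation: the same file reopens it, and a copy or the same file under
another name or folder offers it. The function, the `last_location` mapping,
and the paths are hypothetical.

```python
def action_on_open(file_id: str, location: str, last_location: dict) -> str:
    """Hypothetical helper: pick what the pane does with earlier history.

    last_location maps a file ID to the path or URL of its latest conversation.
    """
    if last_location[file_id] == location:
        return "reopen"
    # Same ID at another path: a Save As copy, a rename, or a move.
    return "offer"


history = {"id-123": "/reports/q1.xlsx"}  # made-up ID and path

print(action_on_open("id-123", "/reports/q1.xlsx", history))  # reopen
print(action_on_open("id-123", "/reports/q1-copy.xlsx", history))  # offer
```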

Claude for Word can write a third value, `claude.trackingSwitchedOn`. When the
add-in applies a batch of suggestions as tracked changes in a document that has
Track Changes off, it stores a random identifier under this name and turns
Track Changes on for those writes. It removes the value once Track Changes is
back off.

If the pane closes first, or Word does not turn Track Changes off, the value
stays until the pane next opens in that document with write access. The add-in
then removes it. It also turns Track Changes off, but only if all of these
hold:

* The pane runs in the same browser profile.
* The document is at the same path or URL.
* The batch started less than 10 minutes earlier.
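
The three conditions can be sketched as one check. Local storage, which is
scoped to the browser profile, keeps a copy of the identifier with the start
time and the document's path or URL. The type, field, and function names are hypothetical.

```python
from dataclasses import dataclass
from datetime import datetime, timedelta
from typing import Optional


@dataclass(frozen=True)
class LocalCopy:
    """Hypothetical shape of the copy kept in local storage."""

    marker_id: str
    started: datetime
    location: str


def should_turn_tracking_off(
    doc_marker: str,
    doc_location: str,
    copy: Optional[LocalCopy],
    now: datetime,
) -> bool:
    # The pane must run in the same browser profile, which holds the copy.
    if copy is None or copy.marker_id != doc_marker:
        return False
    # The document must be at the same path or URL.
    if copy.location != doc_location:
        return False
    # The batch must have started less than 10 minutes earlier.
    return now - copy.started < timedelta(minutes=10)


start = datetime(2025, 1, 1, 9, 0)
copy = LocalCopy("m-1", start, "/docs/plan.docx")  # made-up values
soon, late = start + timedelta(minutes=5), start + timedelta(minutes=15)

print(should_turn_tracking_off("m-1", "/docs/plan.docx", copy, soon))  # True
print(should_turn_tracking_off("m-1", "/docs/plan.docx", copy, late))  # False
```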

None of these values holds user information or conversation content. Office
stores them in the file together with a reference to the add-in, so they travel
with the document if it is shared, and the file shows that the add-in was used
with it.

Once the user has signed in or connected and the chat has opened, the **In
this file** switch, under **Auto-open Claude** in the add-in's settings, shows
the value of `Office.AutoShowTaskpaneWithDocument` in the open file. Turning the
switch off stores `false` in the file, which is Microsoft's documented way to
turn automatic opening off, and it stays off until someone turns the switch on
again, which stores `true`. Any change to this setting takes effect once the
file is saved. The setting applies to anyone who opens the file with an add-in
that has the same add-in ID; add-ins with different IDs each keep their own
value. The add-in writes the value and shows the switch in every install,
including those where Office does not support automatic opening. In a file that
is open read-only, the add-in does not show **In this file** and leaves this
setting unchanged.

In a file where `Office.AutoShowTaskpaneWithDocument` has no value yet, the
user's **In files where you've opened Claude** switch, under **Auto-open
Claude** in the add-in's settings, decides what the add-in does when the chat
first opens in that file. While that switch is on, the add-in stores `true` and
**In this file** starts on. While it is off, the add-in leaves this value unset
and **In this file** starts off; the add-in still writes `claude.fileId`. A file
that already holds a value keeps it, regardless of this switch.
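
A minimal sketch of these rules, where `None` stands for a file in which
`Office.AutoShowTaskpaneWithDocument` is unset. The function and parameter names
are hypothetical.

```python
from typing import Optional


def value_after_chat_opens(
    stored: Optional[bool], user_switch_on: bool, read_only: bool
) -> Optional[bool]:
    """Hypothetical helper: the value in the file once the chat has opened."""
    if read_only or stored is not None:
        # Read-only files and files with an existing value are left unchanged.
        return stored
    # Unset value: store true only while the user's switch is on.
    return True if user_switch_on else None


print(value_after_chat_opens(None, user_switch_on=True, read_only=False))  # True
print(value_after_chat_opens(None, user_switch_on=False, read_only=False))  # None
print(value_after_chat_opens(False, user_switch_on=True, read_only=False))  # False
```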

The add-in saves the **In files where you've opened Claude** setting in local
storage with its other settings, so it applies only in the storage the add-in is
using. It does not follow the user to another device or browser, and it can
differ between Office apps on one device: on macOS each Office app has its own
storage, and on Windows two Office apps can have separate storage, as
[Sign-in and credentials](#sign-in-and-credentials) describes.

The **In files where you've opened Claude** setting is on until the user changes
it. It starts off instead in two cases:

* An administrator has turned the default off with the `auto_open.default_on`
  feature control described under
  [Admin feature controls](/docs/office-agents/third-party-platforms#admin-feature-controls).
* The add-in cannot confirm the administrator's settings for the connection in
  use, such as a connection the user chose to keep when the deployment named
  another.

In both cases the user can still turn it on. A choice the user has made stays in
force if an administrator changes the default later.
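
The order of precedence can be sketched as follows, with `None` meaning that the
user has not made a choice. The function and parameter names are hypothetical;
`admin_default_on` stands in for the `auto_open.default_on` control.

```python
from typing import Optional


def switch_is_on(
    user_choice: Optional[bool],
    admin_default_on: bool = True,
    admin_settings_confirmed: bool = True,
) -> bool:
    """Hypothetical helper: resolve the state of the user's auto-open switch."""
    if user_choice is not None:
        # The user's own choice wins over any administrator default.
        return user_choice
    # No choice yet: on only if the settings are confirmed and allow it.
    return admin_settings_confirmed and admin_default_on


print(switch_is_on(None))  # True
print(switch_is_on(None, admin_settings_confirmed=False))  # False
print(switch_is_on(True, admin_default_on=False))  # True
```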

Session logging is a setting in Claude for Excel that writes conversation
summaries into the workbook. It is off by default. A user turns it on in the
add-in's settings or by asking Claude. The setting is saved in local storage,
not in the workbook, so it applies to every workbook opened with that browser
profile. While it is on, Claude keeps a sheet named `Claude Log` as the first
tab of the workbook and adds a row for each exchange, with the date, a summary
of what the user asked, what Claude did, and the result.

The `Claude Log` sheet is ordinary workbook content. It travels with the file
when the file is shared, and it stays in the workbook after session logging is
turned off, until someone deletes it.

### What the add-in reports when a tool call never finishes

The add-in normally deletes a tool call's record in `claude-office-inflight`
when the call ends. If a Claude for M365 add-in that uses the same store opens
and finds a record from a call that began more than 10 minutes earlier, the
usual cause is that Office or the add-in closed during the call. The add-in
sends a usage event for that record, counts it in a metric, and deletes it.

The table below shows what each report adds to the fields that every usage event
or metric carries, which [What leaves the device](#what-leaves-the-device)
describes. Those common fields describe the pane that sends the report, which
can be in a different Office app from the pane that ran the call. Neither report
carries the document's path.

| Added field | Usage event | Metric |
| - | - | - |
| The Office app that ran the call | Yes | Yes |
| That app's version | Yes | No |
| The tool's name or its fixed label | Yes | Yes |
| The pane's and the conversation's IDs | Yes | No |
| The time from the call's start until the record was found | Exact time and one of six ranges | Range |
| Whether an extra protection for the scripts Claude runs was turned on for the pane | Yes | Yes |
| Whether the build that found the record is the build that started the call: yes, no, or unknown | Yes | Yes |
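
A minimal sketch of the cleanup and of which added fields reach each report. All
key names and sample values are hypothetical. The range boundaries and the rule
for an `unknown` build are not listed on this page, so the caller supplies
`to_range` and `same_build` functions.

```python
from datetime import datetime, timedelta

STALE_AFTER = timedelta(minutes=10)


def sweep(records: dict, now: datetime, same_build, to_range):
    """Hypothetical helper: report and delete records older than 10 minutes."""
    events, metrics = [], []
    for key in list(records):  # copy the keys so records can be deleted
        rec = records[key]
        age = now - rec["started"]
        if age <= STALE_AFTER:
            continue  # kept until more than 10 minutes have passed
        metric = {
            "app": rec["app"],
            "tool": rec["tool"],
            "age_range": to_range(age),
            "extra_protection": rec["extra_protection"],
            "same_build": same_build(rec),  # yes, no, or unknown
        }
        # The usage event adds the version, the IDs, and the exact time.
        # Neither report copies the document path.
        events.append({
            **metric,
            "app_version": rec["app_version"],
            "pane_id": rec["pane_id"],
            "conversation_id": rec["conversation_id"],
            "age_seconds": age.total_seconds(),
        })
        metrics.append(metric)
        del records[key]
    return events, metrics


now = datetime(2025, 1, 1, 12, 0)
base = {"app": "Excel", "app_version": "v-demo", "tool": "demo_tool",
        "extra_protection": True, "conversation_id": "c1",
        "path": "/demo.xlsx"}
store = {
    "old": {**base, "pane_id": "p1", "started": now - timedelta(minutes=30)},
    "new": {**base, "pane_id": "p2", "started": now - timedelta(minutes=2)},
}
events, metrics = sweep(store, now, lambda rec: "yes", lambda age: "placeholder range")
print(list(store))  # ['new']
```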

## Sign-in and credentials

Only two of the stores above hold credentials. Local storage holds the signed-in
user's identity: the credential the add-in presents to the model endpoint you
configured. `claude-mcp-gateways` holds an access token, and a refresh token
when the connector issues one, for each connector that your deployment
configures and the user has authorized.

Local storage also holds the Microsoft Entra ID tokens that Microsoft's sign-in
library keeps for the add-in, such as the token that Claude for Outlook uses to
call Microsoft Graph.

While a member is signed in to Claude for Outlook with an organization that
[manages the add-in from the Enterprise Admin Console](/docs/office-agents/admin-console),
the library keeps new tokens for its Microsoft Graph calls only in memory. It
still saves the tokens from an Amazon Bedrock sign-in in local storage,
including a Microsoft Graph access token with the `User.Read` permission. The
library does not remove tokens that it saved in local storage earlier.

The credential for the model endpoint depends on how users sign in:

* A Claude account sign-in stores an access token, and a refresh token that the
  add-in uses to get a new access token.
* A Vertex AI sign-in stores a Google refresh token with the `cloud-platform`
  scope, and the OAuth client ID and client secret that you configured.
* An Amazon Bedrock sign-in stores the user's Entra ID token and sign-in name,
  and short-lived AWS credentials. A Foundry sign-in through Microsoft Entra ID
  stores a short-lived Entra ID access token for the resource that your
  manifest's Entra scope names. A
  [Microsoft sign-in managed from the Enterprise Admin Console](/docs/office-agents/admin-console#set-up-microsoft-sign-in-for-foundry-or-a-gateway)
  stores a short-lived token from Microsoft Entra ID for your gateway or Foundry
  resource, and Microsoft's sign-in library keeps that sign-in's tokens only in
  memory. The add-in renews all of these automatically.
* A gateway token or API key that you configure yourself is held until you
  change it. A gateway token from a bootstrap endpoint is fetched again each
  time the add-in loads, after the gateway rejects a request as unauthorized,
  and shortly before any expiry that the endpoint declares. If the fetch before
  expiry fails, the add-in retries it at growing intervals.
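
To show what the refresh before expiry can look like for a bootstrap token, the
sketch below lists the fetch times. The add-in calls the endpoint about five
minutes before the expiry. If that call fails, it tries again after about a
minute, then at growing intervals of up to 90 minutes, until a call succeeds.
The caller supplies a `grow` function for the intervals, and the function name
is hypothetical.

```python
def refetch_times(
    expiry: float,
    grow,  # caller-supplied: returns the next, longer delay
    attempts: int,  # number of tries to list
    lead: float = 300.0,  # about five minutes before expiry for the first try
    base: float = 60.0,  # first retry after about a minute
    cap: float = 5400.0,  # intervals grow up to 90 minutes
) -> list:
    """Hypothetical helper: times of each fetch if every earlier one fails."""
    times = [expiry - lead]
    delay = base
    for _ in range(attempts - 1):
        times.append(times[-1] + delay)
        delay = min(grow(delay), cap)  # waits grow, up to the cap
    return times


# The lambda is a placeholder growth rule.
print(refetch_times(3600, lambda d: d * 2, attempts=2))  # [3300.0, 3360.0]
```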

Where Office provides storage for the add-in, the add-in also writes a second
copy of the sign-in there, and reads it back when the browser copy is missing.
An exception is a Claude account sign-in to an organization that manages the
add-in from the Enterprise Admin Console. The add-in keeps that sign-in only in
local storage, so members can be asked to sign in again in another Office app.

Signing out deletes both copies of the sign-in, and the connector tokens, from
the storage that the add-in is using. Other Claude task panes that share that
storage sign out too. On macOS each Office app has its own storage, and on
Windows two Office apps can have separate storage. An Office app with its own
storage keeps its sign-in and connector tokens until the user also signs out
there. Signing out does not delete the tokens that Microsoft's sign-in library
keeps.

Signing out also asks Anthropic to revoke the Claude account sign-in that the
task pane holds, including a sign-in to an organization that
[manages the add-in from the Enterprise Admin Console](/docs/office-agents/admin-console),
so that it cannot be used to get new access tokens. The add-in sends this
request once and does not try again if it fails. A separate Claude sign-in in an
Office app with its own storage is not revoked. Signing out does not revoke any
other credential with the service that issued it. That includes the connector
tokens, the tokens that Microsoft's sign-in library keeps, Vertex AI, Amazon
Bedrock, and Foundry sign-ins, and a gateway token or API key.
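
A minimal sketch of the two sign-in copies and of what signing out touches in
one storage location. The class, its fields, and the `revoke` callback are
hypothetical, as is the order of revoking before deleting.

```python
from dataclasses import dataclass, field
from typing import Callable, Optional


@dataclass
class AddinStorage:
    """Hypothetical model of one storage location."""

    browser_copy: Optional[str] = None
    office_copy: Optional[str] = None
    connector_tokens: dict = field(default_factory=dict)
    microsoft_tokens: dict = field(default_factory=dict)

    def load_sign_in(self) -> Optional[str]:
        # The Office copy is read only when the browser copy is missing.
        if self.browser_copy is not None:
            return self.browser_copy
        return self.office_copy

    def sign_out(self, claude_account: bool, revoke: Callable[[str], None]):
        credential = self.load_sign_in()
        if claude_account and credential is not None:
            try:
                revoke(credential)  # one attempt only
            except ConnectionError:
                pass  # no retry if the request fails
        self.browser_copy = self.office_copy = None
        self.connector_tokens.clear()  # deleted locally, not revoked
        # microsoft_tokens is left as it is.


revoked = []
storage = AddinStorage(None, "token-a", {"crm": "t1"}, {"graph": "t2"})
storage.sign_out(claude_account=True, revoke=revoked.append)
print(revoked, storage.microsoft_tokens)  # ['token-a'] {'graph': 't2'}
```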

The add-in does not encrypt these credentials. The boundary protecting the
browser copy is the operating system account: a standard account on the same
machine cannot read it, an administrator account can, and disk encryption,
where the device uses it, covers the device at rest. Where the deployment signs
in to a cloud provider, the credential is obtained on the device and used from
the device. A gateway token or API key that you issue centrally is distributed
to every user's device, so treat it as you would any other shared secret.

> [!WARNING]
>
> An export of a user's add-in data contains these credentials as well as
> conversation text, because the export copies local storage. Treat an export
> folder as a secret. It also holds the connector tokens from
> `claude-mcp-gateways`, so deleting only its local storage folder does not
> remove every credential. A rebuilt machine signs in again regardless.

## When users have to sign in again

A sign-in with a claude.ai account, including one to an organization that
[manages the add-in from the Enterprise Admin Console](/docs/office-agents/admin-console),
expires 27 to 30 days after the user signed in, however often they use the
add-in. Users then sign in again. A sign-in can end sooner, for example when it
is revoked, or when the user signs out in a task pane that shares the same
storage.
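
To estimate when a user will be prompted again, count from the sign-in date
rather than from the last use. A minimal sketch, with a hypothetical function
name and an example date:

```python
from datetime import date, timedelta


def expiry_window(signed_in: date) -> tuple:
    """Hypothetical helper: the dates 27 and 30 days after sign-in."""
    # Usage is not an input, because it does not extend the sign-in.
    return (signed_in + timedelta(days=27), signed_in + timedelta(days=30))


earliest, latest = expiry_window(date(2025, 3, 1))
print(earliest, latest)  # 2025-03-28 2025-03-31
```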

If the add-in asks users to sign in with their Claude account each time they
open it or their browser, the browser or device is probably not keeping the
storage that holds the sign-in. Check for these causes:

* Blocked third-party storage: in Office on the web, where browsers treat the
  add-in's [storage as third-party](#where-the-data-sits-on-macos), a browser
  setting or policy that blocks third-party cookies or site data is likely to
  stop the add-in from saving the sign-in.
* Safari: in Office on the web, Safari is likely to drop the sign-in each time
  it quits, because it keeps an embedded site's storage only until then.
* Private browsing: in Office on the web, closing a private window is likely to
  remove the sign-in.
* Clearing on exit: a browser setting or policy that clears site data, or that
  uses temporary profiles, is likely to remove it each time the browser closes.
* Profile cleanup: on desktop, a virtual desktop that does not keep the user
  profile, or cleanup that deletes Office's add-in storage, is likely to remove
  it.

To keep the sign-in in Office on the web, use a normal window in a browser
other than Safari, with a profile that keeps site data and allows it for
embedded sites.

An Office app or Office account with
[storage of its own](#sign-in-and-credentials) needs its own sign-in.

## Where the data sits on Windows

On Windows the store is split by signed-in Office account. Local storage is one
database for the whole browser profile rather than one per address, which is the
main difference from macOS.

![Windows layout: the webview2 folder contains one folder per signed-in Office account, each holding an IndexedDB folder named after the add-in address and a Local Storage folder shared by every address](https://mintcdn.com/claude-ai/Me8WDdsGcDilWlCG/images/office-agents/data-storage/storage-windows.png?fit=max\&auto=format\&n=Me8WDdsGcDilWlCG\&q=85\&s=c26c373de5dc24f0e3860dab2946fdbc)

If chat history looks missing on Windows, check the signed-in Office account
before anything else. Signing back in to the original account restores the
history with nothing to copy or repair.

If the account is right and the history went missing after a Microsoft 365
update, see
[Chat history and skills missing after a Microsoft 365 update on Windows](#chat-history-and-skills-missing-after-a-microsoft-365-update-on-windows).

## Where the data sits on macOS

On macOS the store is split by Office app instead. Each app runs in its own
sandbox container, so Excel, Word, PowerPoint, and Outlook always keep separate
histories, and local storage sits inside the folder for a single address.

![macOS layout: each Office app has its own container holding one folder per address, each with a per-address LocalStorage SQLite file and an IndexedDB folder that holds one SQLite file per database](https://mintcdn.com/claude-ai/Me8WDdsGcDilWlCG/images/office-agents/data-storage/storage-macos.png?fit=max\&auto=format\&n=Me8WDdsGcDilWlCG\&q=85\&s=64e3ebedf8811892216ceb827d716ba3)
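
The two desktop layouts can be compared with a sketch that returns the values
that select a location on disk. The function, its labels, and the account name
are hypothetical, and it leaves out the case where two Office apps on Windows
have separate storage.

```python
def disk_location(platform: str, kind: str, account: str, app: str,
                  address: str) -> tuple:
    """Hypothetical helper: values that select where a store sits on disk."""
    if platform == "windows":
        if kind == "local_storage":
            return (account,)  # one database shared by every address
        return (account, address)  # IndexedDB folder named after the address
    if platform == "macos":
        return (app, address)  # one container per app, one folder per address
    raise ValueError(f"unsupported platform: {platform}")


URL = "https://pivot.claude.ai"


def apps_share(platform: str) -> bool:
    """Compare Excel and Word for one made-up Office account."""
    excel = disk_location(platform, "indexeddb", "alice", "Excel", URL)
    word = disk_location(platform, "indexeddb", "alice", "Word", URL)
    return excel == word


print(apps_share("windows"), apps_share("macos"))  # True False
```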

Office on the web differs from both desktop platforms. The add-in runs in a
cross-origin frame, so browsers treat its storage as third-party. Tracking
prevention, policies that block third-party cookies, and similar controls
partition or evict it. Browsers evict third-party storage on their own schedule,
so treat chat history in Office on the web as temporary.

## What chat history is keyed to

Sharing a store is not the same as sharing a history list. Each conversation is
stored against a user identity, an organization, and the Office app it was
created in. The list shows only the conversations that match all three for the
session in use.

In a third-party platform deployment without a Claude account sign-in, the
connection must match too: the gateway URL, Foundry resource, Google Cloud
project, or AWS account. See
[Change or update your gateway connection](/docs/office-agents/third-party-platforms#change-or-update-your-gateway-connection).
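
The matching rule can be sketched as a filter over the shared store. The types,
field names, and values are hypothetical, and a `connection` of `None` is
assumed to mark a session with a Claude account sign-in.

```python
from dataclasses import dataclass
from typing import Optional


@dataclass(frozen=True)
class Scope:
    """Hypothetical key for a conversation or for the current session."""

    user: str
    org: str
    app: str
    connection: Optional[str] = None


def is_listed(conversation: Scope, session: Scope) -> bool:
    same_owner = (conversation.user, conversation.org, conversation.app) == (
        session.user, session.org, session.app,
    )
    if not same_owner:
        return False  # still on disk, but hidden from this list
    # Without a Claude account sign-in, the connection must match too.
    return session.connection is None or (
        conversation.connection == session.connection
    )


saved = Scope("u1", "org1", "Excel", "https://gw-a.example.com")
print(is_listed(saved, Scope("u1", "org1", "Excel", "https://gw-a.example.com")))  # True
print(is_listed(saved, Scope("u1", "org1", "Excel", "https://gw-b.example.com")))  # False
```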

When users sign in with a Claude account, that account is the identity. That
includes deployments managed from the Enterprise Admin Console. In other
third-party platform deployments there is no Claude account, so the identity
comes from the Microsoft Entra ID sign-in already present in Office, as a
one-way hash of the directory object ID. The history key holds nothing about
the user in readable form. The hash is the same for that user on every device,
and usage events include it, as described in
[What leaves the device](#what-leaves-the-device).

Office builds without support for nested app authentication cannot supply the
Entra ID sign-in the add-in reads, and other builds sometimes fail to supply
it. When Office does not supply the sign-in, the add-in uses the hash it saved
in local storage the last time Office did. If Office has not supplied it since
that local storage was created, Claude for M365 falls back to a per-installation
identifier, also kept in local storage. This is the same random device
identifier that model requests, feature-flag requests, and usage events carry.

Conversations saved under that identifier stay on that device but belong to
the installation, not to the directory account. Once Office supplies the
sign-in, the add-in stops listing them. They remain on disk, and the add-in
does not move them to the Entra ID sign-in.
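
The fallback order can be sketched as follows. The caller supplies the one-way
hash, and a UUID stands in for the random identifier; the function name and
the local storage keys are hypothetical.

```python
import uuid
from typing import Callable, Optional


def resolve_identity(
    claude_account: Optional[str],
    entra_object_id: Optional[str],
    local_storage: dict,
    one_way_hash: Callable[[str], str],
) -> str:
    """Hypothetical helper: pick the identity that chat history is keyed to."""
    if claude_account:
        return claude_account
    if entra_object_id:
        digest = one_way_hash(entra_object_id)
        local_storage["entra_hash"] = digest  # saved for later failures
        return digest
    if "entra_hash" in local_storage:
        return local_storage["entra_hash"]
    # Last resort: a random identifier created once per installation.
    return local_storage.setdefault("install_id", str(uuid.uuid4()))


def demo_hash(value: str) -> str:
    return f"hash-of-{value}"  # placeholder, not a real hash


storage = {}
before = resolve_identity(None, None, storage, demo_hash)  # per-installation identifier
signed_in = resolve_identity(None, "object-id-demo", storage, demo_hash)
office_failed = resolve_identity(None, None, storage, demo_hash)  # reuses the saved hash

print(before == signed_in, signed_in == office_failed)  # False True
```

Once the hash is saved, this sketch no longer returns the installation
identifier, which is why conversations keyed to it drop out of the list.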

The table below gives the result for each case.

| Situation | Result |
| - | - |
| A user signs out of Claude and signs back in | In Excel, PowerPoint, and Word, the same conversations. Signing out does not change the identity. Outlook conversations in the same storage are deleted. See [Outlook data deleted when a sign-in ends](#outlook-data-deleted-when-a-sign-in-ends) |
| A different person signs in to Office on that device | They see their own conversations, not the previous user's. Where Office doesn't supply the Entra ID sign-in, both people can resolve to the same identity and share one list |
| The same person opens the add-in on a second device | No conversations. Storage is per device and does not sync |
| A user's organization changes, such as joining or leaving a team plan | Earlier conversations stop appearing. They remain on disk under the previous organization |
| A third-party platform deployment without a Claude account sign-in changes its connection, such as to a new gateway URL | Earlier conversations stop appearing until the earlier connection is used again. They still count toward the [50 that each app keeps](#data-retention), so the oldest are deleted as new ones are saved. Signing out to change the connection [deletes Outlook conversations](#outlook-data-deleted-when-a-sign-in-ends) |
| A deployment moves between a Claude account sign-in and a third-party platform, in either direction, other than the move in the next row | Earlier conversations stop appearing. They remain on disk under the previous identity, and the add-in has no path to reach them |
| A third-party platform deployment moves to the Enterprise Admin Console | After a member connects, conversations made through that same connection move to their Claude account the next time the add-in loads. Conversations tied to a Microsoft account wait until Office confirms that account. Conversations made through any other connection stop appearing and remain on disk. Signing out first, as the [member steps](/docs/office-agents/admin-console#sign-in-as-a-member) ask, deletes all Outlook conversations in the same storage |

Changing connection mode is an identity change, and the history list follows
the identity. It deletes nothing in Excel, PowerPoint, or Word. Outlook
conversations can be deleted, as described in
[Outlook data deleted when a sign-in ends](#outlook-data-deleted-when-a-sign-in-ends).

One store derives identity differently from chat history: the Outlook writing
style guide has no per-installation fallback. Where there is neither a Claude
account sign-in nor an Entra ID identity that Office can read, the add-in has no
per-user key to mark a style guide with. In that case it does not learn a
writing style from sent mail, does not offer the "Learn my writing style"
button, and does not send a style guide that an earlier version built. Text the
user types into the Writing style field still works.
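
A minimal sketch of that rule, where the per-user key is simply absent when
neither identity is available. The function and the feature labels are
hypothetical.

```python
from typing import Optional


def style_features(
    claude_account: Optional[str], entra_hash: Optional[str]
) -> dict:
    """Hypothetical helper: which writing style features are available."""
    # No installation identifier is accepted here, unlike chat history.
    has_user_key = bool(claude_account or entra_hash)
    return {
        "learn_from_sent_mail": has_user_key,
        "show_learn_button": has_user_key,
        "send_existing_guide": has_user_key,
        "use_typed_style_text": True,  # works with or without a key
    }


features = style_features(None, None)
print([name for name, on in features.items() if on])  # ['use_typed_style_text']
```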

## Data retention

The table below shows how long Claude for M365 keeps each kind of local data.
Users can also delete their saved conversations at any time, as described after
the table.

| Store | Retention |
| - | - |
| `claude-chat-history`, `claude-chat-history-second` | In each, the 50 most recent conversations per user, per organization, per Office app. The add-in deletes older conversations automatically |
| Any store | When the browser profile runs out of storage quota, the oldest conversations are deleted to make room. In Office on macOS and in Safari, none are deleted this way: a conversation that no longer fits stops being saved, so messages after its last save are not kept |
| `claude-memory` | A note is kept until it is deleted or the browser profile is wiped. Claude can delete a note, for example when the user asks it to forget something. When Claude saves a note, the chat shows a notice with an Undo button, which removes the note or restores its earlier text. There is no setting to view or delete notes, and deleting saved conversations does not delete notes |
| `claude-office-inflight` | Each record is deleted when its tool call ends, or when the user stops Claude, starts a new chat, or opens a saved conversation. It is also deleted while Claude waits for the user to answer a question or approve an action, and written again afterwards. If Office or the add-in closes or reloads during the call, the record is deleted the next time a Claude for M365 add-in that uses the same store opens, once more than 10 minutes have passed since the call began |
| Crash-detection data from versions of December 3 to 7, 2026 | Those versions also kept one record in `claude-office-inflight` for each open pane, and left one marker in local storage for each pane that closed. A record held a random ID, the Office app, when the pane loaded and last updated the record, whether it was visible, and what it was doing, including the name of a running tool call. It also held whether a script that Claude ran had used one group of the add-in's PowerPoint helper functions, whether the pane held a browser lock, and whether the browser had announced that the pane was closing. A marker held only the random ID. Neither held document, conversation, or account details. Current versions keep neither, and delete any they find each time a Claude for M365 add-in that uses the same store opens |
| `claude-office-snipped-results` | Content that an earlier version of the add-in left here is deleted when the user starts a new chat, deletes all chats, or opens a saved conversation, and the first time in a new chat that Claude moves content out of its working context or asks for moved content back. In Excel, PowerPoint, and Word on macOS, the add-in can delete the whole store when the browser profile runs out of storage quota, to make room for conversations. Saved conversations are not affected, because each saved conversation holds its own copy of that content. Local storage holds the time of the add-in's last attempt to delete this store |
| Claude for Outlook data | Also deleted at a sign-out or an account switch. See [Outlook data deleted when a sign-in ends](#outlook-data-deleted-when-a-sign-in-ends) |
| Sensitivity label list in local storage | Removed when the user signs out. A list that is 7 days old is removed the next time the add-in reads it |
| Everything else | Kept until the user deletes it or the browser profile is wiped |
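
The count and age limits in the table can be modeled in a few lines, which may
help when you check a retention policy against them. This is a minimal sketch,
not the add-in's code. The `Conversation` type and the function names are
hypothetical, and the caller passes conversations most recent first.
Only the limits of 50 conversations, 10 minutes, and 7 days come from the table.

```python
from collections import defaultdict
from dataclasses import dataclass
from datetime import datetime, timedelta

MAX_CONVERSATIONS = 50                  # Per user, organization, and Office app.
INFLIGHT_GRACE = timedelta(minutes=10)  # For records left by a close or reload.
LABEL_LIST_MAX_AGE = timedelta(days=7)  # For the sensitivity label list.


@dataclass(frozen=True)
class Conversation:
    """Hypothetical shape of one saved conversation."""
    id: str
    user: str
    org: str
    app: str


def conversations_to_keep(database: list[Conversation]) -> list[Conversation]:
    """Apply the cap to one chat history database, given most recent first."""
    groups = defaultdict(list)
    for conversation in database:
        key = (conversation.user, conversation.org, conversation.app)
        groups[key].append(conversation)
    kept = []
    for group in groups.values():
        kept.extend(group[:MAX_CONVERSATIONS])
    return kept


def inflight_is_stale(call_started: datetime, now: datetime) -> bool:
    """Checked when an add-in opens: more than 10 minutes since the call began."""
    return now - call_started > INFLIGHT_GRACE


def label_list_is_expired(saved: datetime, now: datetime) -> bool:
    """Checked when the list is read: 7 days old or older."""
    return now - saved >= LABEL_LIST_MAX_AGE
```

The cap applies to each chat history database separately, so
`conversations_to_keep` would run once per database. Both age checks run only
when an add-in opens or reads the data, so stale data stays on a device where
no add-in is opened.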

Users clear their own conversations from the add-in's settings. Under "Chat
history", "Delete all" removes every saved conversation for that user in that
Office app and starts a new chat. In Claude for Outlook, "Delete all" also
deletes what Claude has learned about the user's writing, as described next.

In Claude for Outlook, users can also delete what Claude has learned about their
writing. Under "Writing style" in the add-in's settings, "Delete what Claude has
learned about my writing" does the following on that device:

* Deletes the user's writing style guide, scratchpad, saved edits to drafts, and
  draft preferences from `claude-mail-style`.
* Empties the Writing style field, including text the user typed there.
* Removes the draft preferences summary from the Instructions field, unless its
  marker lines or its opening words have been edited, or a line has been added
  between the marker lines.
* Removes from the Instructions field the writing-style note that versions from
  April 13 to 17, 2026 added, along with anything else between that note's
  marker lines.
* Stops a read of sent mail that is in progress, or keeps it from saving
  anything.
* Starts a new chat, because the open one holds scratchpad text. A chat that is
  open in another pane stays open, and can no longer save the scratchpad if it
  had read it.

This action does not delete memory notes. It also does not delete saved
conversations, which can hold scratchpad text and proposed writing style changes
from earlier messages. It cannot delete anything already sent to the model
endpoint.
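
The cleanup of the Instructions field treats the summary and the older note
differently: a summary whose marker lines or opening words were edited survives a deletion. The
following is a minimal sketch of that difference, not the add-in's code. The
marker lines, the opening words, and `clean_instructions` are all hypothetical
placeholders.

```python
# Hypothetical marker lines and opening words, not the add-in's real text.
SUMMARY_START = "[draft preferences start]"
SUMMARY_END = "[draft preferences end]"
SUMMARY_OPENING = "Draft preferences:"
NOTE_START = "[writing style start]"
NOTE_END = "[writing style end]"


def clean_instructions(text: str) -> str:
    """Remove the summary and the older note from the Instructions text."""
    lines = text.split("\n")
    kept = []
    i = 0
    while i < len(lines):
        window = lines[i:i + 3]
        if (len(window) == 3
                and window[0] == SUMMARY_START
                and window[1].startswith(SUMMARY_OPENING)
                and window[2] == SUMMARY_END):
            # Strict match: one recognizable line between unedited markers.
            i += 3
        elif lines[i] == NOTE_START and NOTE_END in lines[i + 1:]:
            # Loose match: drop everything up to the note's closing marker.
            i = lines.index(NOTE_END, i + 1) + 1
        else:
            kept.append(lines[i])  # Anything unrecognized stays in the field.
            i += 1
    return "\n".join(kept)
```

In this sketch, one line added between the summary's markers breaks the strict
match, so the whole summary stays. A line added between the note's markers is
removed with the note.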

Where several users share a browser profile, data stored under another user's
key stays. Those users share the Writing style and Instructions fields, so both
fields change for all of them. Data stored while the add-in had no per-user key
is deleted too, because it may be this user's.

If Office has not yet told the add-in which user is signed in, the add-in cannot
tell whether data stored under an earlier Office identity is this user's. If
that identity has data, the add-in leaves it and says that some of it could not
be deleted. The user can close and reopen the add-in, then delete again.
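
The rules for a shared browser profile can be sketched as one pass over the
stored records. This is an illustration under assumptions, not the add-in's
code. The `Record` fields, the `user_keys` set, and `plan_deletion` are
hypothetical names.

```python
from dataclasses import dataclass
from typing import Optional


@dataclass(frozen=True)
class Record:
    """Hypothetical stored item and the per-user key it was saved under."""
    name: str
    key: Optional[str]                      # None: saved with no per-user key.
    keyed_to_office_identity: bool = False


def plan_deletion(records: list[Record], user_keys: set[str],
                  office_identity_known: bool):
    """Return (names to delete, names to keep, whether to warn the user)."""
    delete, keep = [], []
    warn = False
    for record in records:
        if record.key is None or record.key in user_keys:
            # The user's own data, or unkeyed data that may be theirs.
            delete.append(record.name)
            continue
        keep.append(record.name)
        if record.keyed_to_office_identity and not office_identity_known:
            # Ownership is unknown, so keep it and report a partial deletion.
            warn = True
    return delete, keep, warn
```

After the user reopens the add-in and Office reports who is signed in, the same
pass can tell whether the leftover record belongs to this user.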

Apart from the sensitivity label list, data on the device has no expiry by age.
There is no administrator-configurable retention window, and Claude for M365
does not inherit custom data retention settings configured for your
organization. If your policy requires a retention limit on this data, the
practical control is the device profile lifecycle, such as roaming-profile
cleanup or reimaging, rather than a setting in the add-in.

### Outlook data deleted when a sign-in ends

At a sign-out or an account switch, the add-in deletes Claude for Outlook data
from the storage that it is using. Deleted data cannot be recovered, because
no server keeps a copy to restore it from. The add-in deletes the following:

* Saved Outlook conversations and their attachments.
* The writing style guide, scratchpad, saved edits to drafts, and draft
  preferences in `claude-mail-style`.
* The text in the Writing style field, and the text that Claude added to the
  Outlook Instructions field.
* Everything in `claude-office-snipped-results` except the time of that deletion.

Conversations in Excel, PowerPoint, and Word are kept, and so are memory notes.
The table below shows when the deletion happens.

| Event | When the data is deleted | Whose data is deleted |
| - | - | - |
| The user signs out in Outlook, or in an Office app that shares its storage | Immediately, after the user confirms | Every user's |
| A different Claude account opens Claude for Outlook, and the previous account left conversations or writing style data | When the user selects "Delete and continue". Selecting "Use another account" signs out and deletes nothing | The previous account's |

The Writing style and Instructions fields are shared by all users of the
storage, so a deletion can change them for the signed-in user too.

A deletion that is interrupted is tried again when a task pane next opens, up
to five times. An account switch is noticed only if the previous account was
signed in on a version of the add-in that has this behavior.
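
The retry rule amounts to a bounded counter that persists between pane loads.
This is a minimal sketch. The `state`
dictionary, which stands in for persistent storage, and `on_pane_open` are
hypothetical.

```python
from typing import Callable

MAX_RETRIES = 5  # An interrupted deletion is tried again up to five times.


def on_pane_open(state: dict, delete: Callable[[], bool]) -> None:
    """Retry a pending deletion. `state` stands in for persistent storage."""
    if not state.get("pending"):
        return  # Nothing was interrupted.
    if state.get("retries", 0) >= MAX_RETRIES:
        return  # Out of retries.
    state["retries"] = state.get("retries", 0) + 1
    if delete():  # Hypothetical: returns True when the deletion finishes.
        state["pending"] = False
```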

If a Claude account sign-in is revoked, expires, or ends on a network failure,
nothing is deleted until one of the two events in the table happens. On a
third-party platform connection, only signing out deletes this data, unless the
organization manages the add-in from the Enterprise Admin Console. In that case,
both events apply to the organization's members.

In Claude for Government, only signing out deletes this data.
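
The table and the exceptions above combine into one decision. The following is
a minimal sketch of that decision for review purposes, not the add-in's code.
The event names, deployment names, and parameters are hypothetical. The two
button labels come from the table.

```python
from typing import Optional

# Hypothetical deployment names. An account switch deletes data only in these.
SWITCH_DELETES = {"claude_account", "admin_console"}


def deletion_scope(event: str, deployment: str, *, confirmed: bool = False,
                   choice: str = "", previous_left_data: bool = False,
                   switch_noticed: bool = True) -> Optional[str]:
    """Return whose Outlook data is deleted, or None if nothing is."""
    if event == "sign_out":
        # Applies in every deployment, once the user confirms.
        return "every user" if confirmed else None
    if event == "account_switch":
        if deployment not in SWITCH_DELETES:
            return None  # Other third-party connections, Claude for Government.
        if not (switch_noticed and previous_left_data):
            return None
        # "Use another account" signs out and deletes nothing.
        return "previous account" if choice == "Delete and continue" else None
    # A revoked, expired, or dropped sign-in deletes nothing by itself.
    return None
```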

## What leaves the device

The table below covers each category and its destination, so you can scope a
review to the paths that carry content off the endpoint.

| Data | Where it goes |
| - | - |
| Conversation text, attachments, and the document content Claude is asked to work with | The model endpoint your deployment is configured for. In third-party platform deployments that is your own Vertex AI, Bedrock, Azure, or gateway endpoint |
| Files that a user attaches, with a Claude account sign-in | Uploaded to Anthropic with the user's Claude sign-in when the user attaches them, before the message is sent. Each file expires 28 days after the add-in uploads it. If Anthropic does not accept an expiry for the user's organization, the add-in uploads the file with no expiry. The add-in does not delete files itself. Earlier versions of the add-in set no expiry on the files they uploaded. The add-in started setting an expiry on September 15, 2026. If the organization's Claude settings turn off "Code execution and file creation", or the add-in can't read those settings, the add-in does not upload files and Claude does not run code on Anthropic's servers. The add-in reads the files on the device and sends what Claude reads from them, and attached images, to the model endpoint |
| Dictated audio, with a Claude account sign-in | Streamed through Anthropic's server at `pivot.claude.ai` to Anthropic's transcription service while the user dictates. The transcribed text returns the same way. See [Use dictation in Claude for M365](/docs/office-agents/dictation) |
| Icon search words in PowerPoint, with a Claude account sign-in | When Claude searches Microsoft's icon library, the search words that Claude writes go through Anthropic's server at `pivot.claude.ai` to Microsoft's icon service. The add-in asks Claude for a single noun, such as "chart", but does not limit what Claude writes, so the words can reflect the conversation or the presentation. The request to Microsoft does not include the user's account or email address. Icon search is not available in third-party platform deployments, although earlier versions of the add-in offered it there |
| Chat history, uploaded skills, and connector registrations | Not synced between devices and not backed up on any server. The exception is a skill that a user saves with **Save to claude.ai**, which the add-in stores in the user's Claude account and not in `claude-local-skills`. That option appears only when the add-in connects to claude.ai with a Claude account. The add-in still sends the contents of chat history and skills to the model endpoint when Claude uses them, as the rows above describe. Every chat request includes the name and description of each skill that is turned on. With a Claude account sign-in, it also includes the name and description of each plugin the user has turned on, with the names of its skills and connectors, and the organization's Claude settings can turn skills off, which stops both. When Claude uses a skill, the add-in also sends the skill's instructions and Markdown files. With a Claude account sign-in, files attached in a chat are also uploaded to Anthropic, unless code execution is off |
| Claude for Outlook writing style guide, draft preferences, and scratchpad | Not synced between devices and not backed up on any server. The add-in reads sent mail to build the style guide only when the user has just agreed to it, once for each agreement, and stores no standing agreement. It asks during setup if Claude can already reach the mailbox. Wherever the add-in has a per-user key to mark the guide with, as described in "What chat history is keyed to", Settings has a "Learn my writing style" button under Writing style. The button first says what Claude will read, and the read runs after the user confirms. Learning the style again takes the same button and the same confirmation. Nothing else starts this read: not loading the add-in, a new chat, a change of user, a timer, or an earlier attempt that failed. To build the guide, the add-in sends recent sent mail, with the first recipient's address of each message, to the model endpoint. Earlier versions built the guide without asking. When the chat pane finds such a guide and can tell that it is this user's, it asks whether to use it or delete it, and reads nothing either way. A guide that it cannot tell is this user's, such as one whose Voice pattern or Notes lines the user has edited, stays in the field and is not sent, and Settings says so. If the user has removed enough of a guide's labelled lines, the add-in treats what is left as the user's own text and sends it with chat requests. Learning draft preferences from the user's edits to drafts is off unless Anthropic turns it on. While it is on, the add-in saves the user's edits to drafts on the device, sends them to the model endpoint to build the draft preferences, and adds a summary of the draft preferences to the Instructions field in Settings. Turning it off does not delete edits to drafts or draft preferences already saved on the device, and does not remove a summary already added to the Instructions field. The user can delete that summary in Settings. When the user says in chat how drafts should sound, Claude can propose a change to one line of the Writing style field, or to one sentence of a long line. A card shows the new text and the text it replaces, and the change is saved only if the user allows it. Proposing or saving a change does not start a read of sent mail. Claude does not propose changes if the user has turned off "Let Claude suggest improvements" under Instructions in Settings. Every Outlook chat request includes the Instructions field and any text the user wrote or allowed in the Writing style field. It includes a guide built from sent mail only for the user who agreed to build it or to use it. Versions of the add-in from April 13 to 17, 2026 wrote a short writing-style note into the Instructions field between two marker lines, and chat requests leave that note out. The add-in puts the draft preferences summary on one line between two marker lines. While learning draft preferences is off, chat requests leave out a summary that is still in that form. If those lines have been edited, the add-in may not recognize the summary, and then sends it with the rest of the Instructions field. Every message the user sends in Outlook includes the scratchpad. The user can delete this data from the device, with the exceptions described in [Data retention](#data-retention) |
| Sign-in credentials | To the services the sign-in is for, with two exceptions described last. A Bedrock sign-in sends the Entra ID token to AWS, which exchanges it for short-lived credentials. A Claude account token also goes to `claude.ai` with feature-flag requests. While the user dictates, it also goes to Anthropic's server at `pivot.claude.ai`, which uses it to open the connection to Anthropic's transcription service. The exceptions: a credential that you put in the query string of the manifest URL also reaches Anthropic's server at `pivot.claude.ai` each time the add-in loads, and the server's request logs record it. A Vertex AI sign-in also returns Google's one-time authorization code to `pivot.claude.ai` in the query string, where request logs can record it. The code cannot be exchanged for a token without your OAuth client secret, so keep the client secret out of the manifest URL query string too. See [Keep credentials out of the manifest URL query string](/docs/office-agents/third-party-platforms#keep-credentials-out-of-the-manifest-url-query-string) |
| Identifiers on model requests | Each request for a model response carries the name of the add-in, a random identifier for the device, and a session ID. For a chat message, the session ID is the conversation's ID. The add-in also sends helper requests to the same endpoint. In every Office app, they summarize a long conversation, write the status line shown while Claude thinks, and, when memory is on, check an entry before Claude saves it. In Word and PowerPoint, they check how the document or a slide looks after Claude edits it, and in Word they also check Claude's reasoning before it edits legal language. In Outlook, they rewrite a passage the user selects in a draft, learn the user's writing style from recent sent mail each time the user agrees to it, and, while learning draft preferences is on, learn draft preferences from the user's edits to drafts. Each helper request carries a session ID made from the kind of helper request, the device identifier, and the date in UTC, so helper requests of one kind from one device on one day share a session ID. With a Claude account sign-in, requests also carry the user's account ID. In third-party platform deployments, requests carry no account ID and no email address. The short test requests that the add-in sends to check which models and features your endpoint supports, such as web search and code execution, carry none of these values |
| Feature-flag requests | In every deployment, the add-in asks `claude.ai` which features to show. Each request includes the device identifier, the Office app, and, when the user is signed in to Office, the Entra ID tenant ID. With a Claude account sign-in, it also includes the user's email address, account ID, and organization ID. In every deployment, the add-in sends a usage event for each feature variant it showed. With a Claude account sign-in, the add-in also sends each variant it showed directly to Anthropic, with the organization ID |
| Usage events | Sent to Anthropic's server at `pivot.claude.ai`, which forwards them to Anthropic's event logging service. Each event has a name and properties such as counts, durations, the model, and the Office app with its platform and version, with the device identifier and an ID for the task pane session. With a Claude account sign-in, events also carry the account and organization IDs. Before sending an event, the add-in removes the fields known to carry file names, file paths, error text, and the names of your connectors and their tools. The filter matches field names, so it does not remove such text from a field it does not name. Events that load an Excel workbook or a PowerPoint presentation carry an unsalted hash of the file's path or address. With a Claude account sign-in, a user can rate a response and add a comment. The comment reaches Anthropic's server, which forwards the comment's length but not its text. When a user types a job role that is not on the list, the server forwards that the user chose Other, but not the text |
| Identifiers from Office on usage events | When the user is signed in to Office, usage events also carry the Entra ID tenant ID, the domain of the user's email address, and the hash described in [What chat history is keyed to](#what-chat-history-is-keyed-to). The hash is unsalted, so anyone who knows the user's Entra ID object ID can match it |
| Outlook app and browser details on usage events | In Outlook, most events name which Outlook app is in use. Events sent when one of the add-in's databases is created, opens slowly, opens without its tables, or refuses to open, or when a page stops using one until the page reloads, carry the browser's family, such as Edge, and its major version. The event sent when an operation on saved chat history fails, such as a read, a save, or a delete, carries the browser's family. These events keep nothing else of the browser's user agent |
| Storage figures on a usage event | When an operation on saved chat history fails, such as a read, a save, or a delete, and the browser reports its storage estimate, the event for that failure carries two byte counts, unrounded, as the browser estimates them: how much the add-in has stored in the browser, and the most the browser lets it store |
| Memory figures on a usage event | The event sent when the browser cannot copy a conversation into storage carries the device's RAM as the browser rounds it, such as 8 GB, and the most memory the browser lets the add-in's scripts use, in 1 GB bands from under 1 GB to 4 GB or more. Only browsers built on Chromium report these two figures, including the WebView2 runtime that Office on Windows uses. In other browsers, including the one Office uses on Mac, the event gives them as unknown |
| Error reports sent to Sentry, with a Claude account sign-in | The user's account ID, the type of error, where in the add-in's code it happened, the name of the tool that failed, and other details about what failed, such as IDs and counts. A report also lists the hosts the add-in contacted, which can include a connector's host, and the add-in pages visited before the error. It also carries the browser's user agent string whole, which names the operating system and usually the browser and its version. Before sending a report, the add-in removes the error text, a failed tool's input, and the names of files, skills, and connectors from the fields known to carry them. The filter matches field names, so it does not remove such text from a field it does not name. Until November 2026, error reports also included the text of the error and those names, which could include conversation and document content |
| Error reports sent to Sentry, in third-party platform deployments | Once the add-in has loaded the user's sign-in, each report holds only the type of error, where in the code it happened, the add-in's version, the Office app with its platform and version, the sign-in type, and the name of the built-in tool that failed. Reports sent before that point, such as those from the sign-in page, also include other details about what failed, the hosts the add-in contacted, the add-in pages visited, and the browser's user agent string |
| Crash reports | A metric sent to Anthropic counts errors that the add-in did not catch, with the Office app and its platform and no identifiers. Crash log records go with the add-in's other logs, to Anthropic or your [custom collector](/docs/office-agents/opentelemetry). A crash log record includes the type of error, any HTTP status, where in the add-in's code it happened, the add-in's version, and a session ID, but not the error text. With a Claude account sign-in, the add-in sends the log record only when the organization's settings have loaded and allow third-party analytics. In third-party platform deployments, the add-in sends it unless you manage the add-in from the [Enterprise Admin Console](/docs/office-agents/admin-console) |
| Diagnostic traces, logs, and metrics sent to Anthropic | Counts, durations, error types, the Office API call that failed, the model, request IDs, the names of built-in tools, the Office app and its platform, and a session ID. Metrics also say whether the open file is the sample file that opens when the add-in is installed and whether it is read-only. For that sample file in Word on Windows or Mac, they also give the view that Word shows it in, whether its address has changed since the add-in opened and, if so, whether the new address still looks like the sample file's, and the newest set of Word desktop APIs that this version of Word supports. In Word, they also give the file's Track Changes setting and the kind of list edit Claude attempted: a new bulleted list, a new numbered list, or an item added to a list. For a new list, they also say whether Word accepted the list's style and whether the new paragraphs came out as one list, each from a fixed set of values. In Outlook, when the user presses the button that opens or inserts an email draft that Claude wrote, and the draft isn't already saved in the mailbox, they also give the size of the draft's HTML as one of five ranges, whether it has a table, whether it has a bulleted or numbered list, and whether the add-in changed how its lines are written to fit Outlook's size limit. Traces also carry the Office version and, with a Claude account sign-in, the organization ID. Before sending traces and logs, the add-in removes every field that is not on an allowlist, so they exclude conversation text, document contents, file names, and the names of your connectors and their tools. Before sending metrics, the add-in removes a list of fields that includes file names and connector names |
| Diagnostic traces sent to Anthropic's API, with a Claude account sign-in | The add-in can also send its traces, with fewer fields, to `api.anthropic.com`. Those requests carry the user's Claude account token, which identifies the account. The add-in sends them only once it has loaded the organization's settings and they name no custom collector, and Anthropic's records show that the organization is not HIPAA-regulated. Claude for Government does not send them |
| Telemetry sent to a custom OpenTelemetry collector you configure | A collector set in the claude.ai admin console, in the manifest, in Entra ID claims, or by your bootstrap endpoint receives prompt content and tool inputs and outputs, as [What the collector receives](/docs/office-agents/opentelemetry#what-the-collector-receives) describes. That path skips the allowlist filter by design. A collector named in an administrator-managed settings document, such as the one the Enterprise Admin Console delivers, receives only the kinds of content that document selects, and no conversation or tool content if it selects none. While the add-in has a custom collector's settings loaded, traces and logs go only to that collector, and metrics still go to Anthropic. Until a collector set in the claude.ai admin console has loaded, and after a read of it fails until a later read succeeds, traces and logs go to Anthropic through the allowlist filter, as [Claude Enterprise organizations](/docs/office-agents/opentelemetry#claude-enterprise-organizations) describes. Once the add-in has loaded a collector address that it refuses, as [Address format](/docs/office-agents/opentelemetry#address-format) describes, it sends no traces or logs, to that collector or to Anthropic. Metrics are not affected. See [Audit and observability](/docs/office-agents/enterprise-readiness#audit-and-observability) |
| Office's language on a metric | Sent to Anthropic with the add-in's other metrics. In Word, the metric that counts Claude's edits says, for an edit to a list, which language Office's menus are in: a two-letter code with no region for the languages the add-in lists, and otherwise only `other` or `unknown`. No other metric carries it, and neither do usage events or the traces and logs sent to Anthropic. The metric value that says what Word's error message matches can show that Word's messages are in English |
| What Word's error message matches, on a metric | Sent to Anthropic with the add-in's other metrics. When Word refuses an edit that Claude makes with its text or list editing tools, or a suggestion from Claude, the metric that counts it says, from a fixed set of values, which sentence or error code on a fixed list Word's error message matches. Word translates its messages, so a matched sentence also shows that they're in English. For any other message, it says only that the message isn't on the list, or that it's an error code that isn't on the list. The metric doesn't include the message itself. Edits that Claude makes by running a script aren't counted this way. No other metric includes this, and neither do usage events or the traces and logs sent to Anthropic |
| How a draft goes into an open email, on a metric | Sent to Anthropic with the add-in's other metrics. In Outlook, when the user presses Insert on an email draft that Claude wrote, the metric that counts the press says, from fixed sets of values, whether the email being written is HTML or plain text, or that Outlook didn't say, and which Office call put the draft's text in or was refused. It also says, in broad ranges, how long before the press Outlook last reported that another item was open, or that it hasn't since the add-in loaded, and, in classic Outlook for Windows, which range of builds Office's build number falls in. Usage events and traces don't include these labels. They do include Office's version |
| Which limit a draft that didn't open is over, on a metric | Sent to Anthropic with the add-in's other metrics. In Outlook, when the user presses Open on an email draft that Claude wrote and Outlook doesn't open it, the metric that counts the press can say, from a fixed set of values, which of these the add-in counts as over Outlook's limits: the subject, the number of recipients, one recipient's name or address, or the draft's HTML. Usage events and traces don't include this label |
| Whether a saved draft that didn't open still exists, on a metric | Sent to Anthropic with the add-in's other metrics. In Outlook, when the user presses Open on a draft that Claude saved in the mailbox and Outlook refuses to open it, the add-in asks Microsoft Graph whether the draft still exists. If Graph doesn't say that the draft is gone, the metric that counts the press says whether Graph said that it still exists or the add-in couldn't find out. Usage events and traces don't include this label. If Graph says that the draft is gone, the metric and usage events say so |
| Details of Claude's scripts and failed tool calls, on diagnostic traces | For Office.js scripts that Claude asks to run in the Excel add-in's chat, including some that the user then declines, whether the script's text contains `.charts`. For a failed tool call in any add-in, where the error reports them, the Office API's error code, from a fixed list or `other`, and whether the error came from a chart object. These fields hold only those fixed values, never the script or the error's text. They go wherever the add-in sends its other traces. A collector named in an administrator-managed settings document also gets them on log records, even with traces off. The `agent.tool_execution` table in [Configure a custom OpenTelemetry collector](/docs/office-agents/opentelemetry) lists them |
| The pane's height on a metric | The add-in sends these values to Anthropic with its other metrics. The metric that counts permission prompts shown in the conversation says how tall the add-in's pane and the conversation in it are, each as one of a few ranges of pixels, and how much of the prompt's heading and buttons is in view. It also says how the prompt's buttons are laid out and whether the prompt is of a more sensitive kind: one that shows a tool's input, carries a security warning, or lists a destructive or security-flagged operation or a search of the mailbox. The metric that counts answered prompts says whether the answer came from a mouse, finger, or pen, from a key pressed on one of the prompt's buttons, or from a key pressed elsewhere in the pane. It also says whether the Enter key was pressed while the prompt was open and no control in the pane had the keyboard's focus. These are fixed values, never the prompt's text. No other metric carries the heights, how a prompt was answered, or whether Enter was pressed, and neither do usage events |
| Browser, memory, and storage details on metrics | Sent to Anthropic with the add-in's other metrics. Metrics for a database that is created, opens slowly, opens without its tables, or refuses to open, for a page that stops using one until the page reloads, and for a failed operation on saved chat history, carry the browser's family. For a database that refuses to open, and for a page that stops using one, they also carry the browser's major version. The metric for a conversation that the browser could not copy into storage carries the device's RAM as the browser rounds it, and the memory limit for the add-in's scripts in 1 GB bands. When the browser refuses to save a chat for lack of room, a metric carries how much the add-in has stored in the browser, in broad ranges, not exact figures. No metric carries the storage byte counts |
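
Three mechanisms in the table matter most in a privacy review: the two kinds of
field filter, the unsalted hashes, and the session ID on helper requests. The
following is a minimal sketch of how each behaves, not the add-in's code. The
field names and the function names are hypothetical, the caller supplies the
hash, and the session ID appears only as the parts it is made from.

```python
from datetime import datetime, timezone
from typing import Callable, Optional

# Hypothetical field names. The add-in's real lists are not shown here.
REMOVED_FIELDS = {"file_name", "file_path", "error_text", "connector_name"}
ALLOWED_FIELDS = {"count", "duration_ms", "error_type", "model", "app"}


def filter_usage_event(event: dict) -> dict:
    """Drop named fields. Text in any other field passes through."""
    return {k: v for k, v in event.items() if k not in REMOVED_FIELDS}


def filter_trace(trace: dict) -> dict:
    """Keep only allowlisted fields. Every unnamed field is dropped."""
    return {k: v for k, v in trace.items() if k in ALLOWED_FIELDS}


def match_hash(
    observed: str, candidates: list[str], unsalted_hash: Callable[[str], str]
) -> Optional[str]:
    """With no salt, anyone holding a candidate value can confirm a match."""
    return next((c for c in candidates if unsalted_hash(c) == observed), None)


def helper_session_parts(kind: str, device_id: str, when: datetime) -> tuple:
    # The three parts the session ID is made from. `when` is tz-aware.
    day = when.astimezone(timezone.utc).date().isoformat()
    return (kind, device_id, day)
```

A file name placed in an unlisted field such as `detail` survives
`filter_usage_event` but not `filter_trace`. Because the session ID uses the
date in UTC, it can change in the middle of a local working day.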

When you
[manage the add-in from the Enterprise Admin Console](/docs/office-agents/admin-console),
members sign in with a Claude account. The following applies to them:

* Feature-flag requests, usage events, and the session records that Sentry
  keeps, which count sessions and crashes, carry the identifiers described for
  a Claude account sign-in.
* The identifiers on these members' model requests include no account ID and no
  email address. With Microsoft sign-in, the token that the add-in sends to your
  gateway or Foundry resource identifies the member.
* Once a member has connected to your provider, error reports follow the row for
  third-party platform deployments. Before that, they follow the row for a
  Claude account sign-in.
* Files that these members attach are not uploaded to Anthropic, and dictation
  and icon search are not available to them.
* The add-in does not send these members' diagnostic traces to
  `api.anthropic.com`.
* Your organization's setting that turns off third-party analytics does not
  apply to these members.
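
Members managed from the Enterprise Admin Console match a Claude account sign-in
on some paths and a third-party platform deployment on others. The following
sketch puts the three cases side by side, using only the statements on this
page. The deployment names, field names, and `error_report_row` are
hypothetical.

```python
from dataclasses import dataclass


@dataclass(frozen=True)
class Paths:
    """Hypothetical summary. True means that the path can apply."""
    account_id_on_usage_events: bool
    account_id_on_model_requests: bool
    file_upload_to_anthropic: bool      # Also needs code execution turned on.
    dictation_and_icon_search: bool
    traces_to_anthropic_api: bool       # Subject to the conditions in the table.
    analytics_setting_applies: bool


DEPLOYMENTS = {
    "claude_account": Paths(True, True, True, True, True, True),
    "admin_console": Paths(True, False, False, False, False, False),
    "third_party": Paths(False, False, False, False, False, False),
}


def error_report_row(deployment: str, connected_to_provider: bool) -> str:
    """Name the table row that describes this user's Sentry error reports."""
    if deployment == "admin_console":
        # The row changes once the member connects to your provider.
        return "third_party" if connected_to_provider else "claude_account"
    return deployment
```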

Until September 23, 2026, Anthropic's server sent usage events to Segment, a
third-party analytics service. These included the text of rating comments and
any job role a user typed during onboarding or in a later survey.

With a Claude account sign-in, the add-in stops sending error reports and most
usage events for an organization whose Claude settings turn off third-party
analytics. The setting covers usage events even though they go to Anthropic
rather than to a third party. The add-in applies the setting once it has loaded
the organization's settings, so events from before that point, such as those
during sign-in, can still be sent.

The setting does not stop the following:

* A small set of usage events that can stay on after the add-in loads the
  organization's settings. These carry no conversation content, file contents,
  or file names.
* Session records sent to Sentry before the add-in has loaded the organization's
  settings. These records count sessions and crashes. They can include the
  user's account ID, and the add-in sends each with the browser's user agent
  string.
* Feature-flag requests, and the feature variants the add-in sends directly to
  Anthropic.
* The identifiers on model requests.
* The traces, logs, and metrics sent to Anthropic, other than crash log records.
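
The effect of the setting depends on the kind of data and on whether the
organization's settings have loaded. This is a minimal sketch for a Claude
account sign-in, not the add-in's code. The kind names and `can_be_sent` are
hypothetical.

```python
# Hypothetical names for the kinds of data described on this page.
NEVER_STOPPED = {"retained_usage_event", "feature_flag", "model_identifiers",
                 "trace", "log", "metric"}
STOPPED_AFTER_LOAD = {"error_report", "usage_event"}


def can_be_sent(kind: str, settings_loaded: bool, analytics_on: bool) -> bool:
    """Say whether this kind of data can leave the device."""
    if kind in NEVER_STOPPED:
        return True
    if kind == "crash_log_record":
        # Waits for the settings, and is sent only if they allow analytics.
        return settings_loaded and analytics_on
    if kind in STOPPED_AFTER_LOAD:
        # The setting cannot apply until the add-in has loaded it.
        return analytics_on or not settings_loaded
    raise ValueError(f"unknown kind: {kind}")
```

Crash log records and error reports differ before the settings load: the first
are held back, and the second can still be sent.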

In third-party platform deployments, including those managed from the
Enterprise Admin Console, no add-in setting stops usage events or error reports.
You can block the Sentry host listed in the
[network allowlist](/docs/office-agents/third-party-platforms#network-allowlist).
Blocking it does not stop the crash reports sent to Anthropic.

## Chat history and skills missing after a Microsoft 365 update on Windows

After the September and October 2026 Microsoft 365 updates for Windows
(Versions 2608 and 2609), Office can open the Claude add-in with a new, empty
storage folder. The add-in then no longer lists earlier chat history or
uploaded skills, and it can ask the user to sign in or show its first-run
screens again. The Instructions field in Settings is empty too, and in Outlook
so is the Writing style field. Nothing is deleted: the earlier data stays on
the device in the folder Office used before, but the add-in can't reach it and
support can't restore it into the add-in. The add-in can also open with empty
storage after a later update.

Anthropic is working with Microsoft on this behavior. In the meantime, these
are the best options:

* Don't clear the Office add-in cache. Clearing it deletes the earlier data.
* Save uploaded skills you rely on to your Claude account: in the **Skills**
  menu, hover over a skill you uploaded and click the cloud icon, **Save to
  claude.ai**. The icon appears only when the add-in connects to claude.ai
  with a Claude account. In third-party platform deployments, including those
  managed from the Enterprise Admin Console, and in Claude for Government,
  there is no cloud icon, so keep the original file of each skill you upload,
  and copy the text of a drafted or edited skill from **Edit skill**.
* Keep a record of any conversation you need with **⋮ > Download Transcript**.
  You can't load the file back into the add-in. For a long conversation, the
  file can hold summaries in place of some earlier messages.
* Keep a copy of your Instructions in a document, so that you can enter them
  again after an update empties them. Each Office app keeps its own: in each
  app you use, open **⋮ > Settings** and copy the text under **Instructions**.
  In Outlook, also copy the text under **Writing style**.
* Ask your IT team to restore the earlier store with the steps below.

### Restore the earlier store on Windows

These steps are for IT administrators. Run them on the affected PC, in a
PowerShell session signed in as the user. They copy the earlier store and leave
its original folders unchanged. They rename the current store's folders rather
than replace them, so the swap can be undone. Undoing the swap takes the copies
out of the add-in, along with anything the user created in them, as
[Undo the swap on Windows](#undo-the-swap-on-windows) describes. The add-in
reads one store at a time, so while the earlier store is in place, chats
created since the update don't appear.

The steps restore only the add-in's IndexedDB databases: chat history, uploaded
skills, and the other databases listed in
[What Claude for M365 stores](#what-claude-for-m365-stores). They do not
restore settings, which the add-in keeps in local storage. Settings include the
text in the Instructions field and, in Outlook, the Writing style field. The
steps leave the current local storage as it is, so settings entered since the
update stay. The user has to enter earlier settings again, from a copy if they
kept one.

In a third-party platform deployment without a Claude account sign-in, earlier
conversations can stay unlisted after the swap, for any of these reasons:

* They were saved under a per-installation identifier, which
  [What chat history is keyed to](#what-chat-history-is-keyed-to) describes. The
  update gave the add-in new local storage with a new identifier, so these
  conversations stay on disk but the add-in doesn't list them.
* They were saved under the Entra ID sign-in, and Office has not supplied the
  sign-in since the new local storage was created. The add-in lists them once
  Office supplies it. An Office build without nested app authentication never
  does, as [What chat history is keyed to](#what-chat-history-is-keyed-to)
  describes.
* They were saved under a different connection, such as an earlier gateway URL.
  The add-in lists them when that connection is used again. Signing out to
  change the connection
  [deletes Outlook conversations](#outlook-data-deleted-when-a-sign-in-ends),
  including restored ones.

Leave the current Local Storage folder in place, and don't copy the earlier one
over it. Local storage is one database for the whole browser profile, so the
earlier folder also holds the earlier sign-in, if there was one, and the data
of every other address that uses the profile.

**1. Back up and list the stores**

Close every Office app, including Outlook, and run the export script from
[Export a user's data before a device is rebuilt](#export-a-user%E2%80%99s-data-before-a-device-is-rebuilt)
with an output folder outside the Office folder. Use a new output folder each
time, because the script replaces an earlier export. Then list every folder
under `%LOCALAPPDATA%\Microsoft\Office\16.0\Wef\webview2` whose name starts
with `https_pivot.claude.ai_0`, with its size and most recent write time:

```powershell theme={null}
Get-ChildItem -Recurse -Depth 8 -Directory -Force "$env:LOCALAPPDATA\Microsoft\Office\16.0\Wef\webview2" |
  Where-Object Name -like 'https_pivot.claude.ai_0*' |
  ForEach-Object {
    $files = Get-ChildItem -Recurse -File -Force $_.FullName
    $newest = ($files | Sort-Object LastWriteTime -Descending | Select-Object -First 1).LastWriteTime
    "{0}`n  {1:N0} bytes, newest file {2}" -f $_.FullName, ($files | Measure-Object Length -Sum).Sum, $newest
  }
```

A store in the older format is a pair of folders whose names end in
`.indexeddb.leveldb` and `.indexeddb.blob`. The WebView2 runtime may
instead keep a store in the newer format: one folder named exactly
`https_pivot.claude.ai_0` inside an `IndexedDB` folder.
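
These naming rules can be sketched as a small function that labels one path
from the listing. This is a minimal sketch, assuming Python 3.9 or later is
available. The name `classify_folder` and its labels are hypothetical, not part
of the add-in or the export script.

```python
from pathlib import PureWindowsPath

PREFIX = "https_pivot.claude.ai_0"


def classify_folder(path: str) -> str:
    """Hypothetical helper: label a listed folder from its path alone."""
    folder = PureWindowsPath(path)
    name = folder.name
    if not name.startswith(PREFIX):
        return "unrelated"
    if name.endswith(".bak"):
        return "renamed by a swap"
    if name == PREFIX:
        # The newer format is this exact name inside an IndexedDB folder.
        return "newer store" if folder.parent.name == "IndexedDB" else "unknown"
    if name.endswith(".indexeddb.leveldb"):
        return "older store, database"
    if name.endswith(".indexeddb.blob"):
        return "older store, attachments"
    return "unknown"
```

The function reads only the path text and never opens the folder. Back up a
folder labeled `unknown` like any other listed folder.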

The export script copies only stores in the older format, and it can skip
one that it doesn't recognize. Before you open any Office app, also copy
every listed folder, with everything in it, into the output folder. Use one
new subfolder for each `IndexedDB` folder, and note the path it came from.

[Treat the output folder as a secret](#sign-in-and-credentials).
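
One way to script that extra copy is to group the matching folders by the
folder that contains them and give each group its own subfolder. This is a
minimal sketch, assuming Python 3.9 or later and that every Office app is
closed. The names `back_up_stores`, `store-N`, and `source-path.txt` are
hypothetical.

```python
import shutil
from pathlib import Path

PREFIX = "https_pivot.claude.ai_0"


def back_up_stores(office: Path, output: Path) -> list[Path]:
    """Hypothetical helper: copy every matching folder, grouped by parent."""
    if output.resolve().is_relative_to(office.resolve()):
        raise ValueError("Choose an output folder outside the Office folder.")

    # Group the matching folders by the IndexedDB folder that holds them.
    webview2 = office / "16.0" / "Wef" / "webview2"
    groups: dict[Path, list[Path]] = {}
    for folder in sorted(webview2.rglob(PREFIX + "*")):
        if folder.is_dir():
            groups.setdefault(folder.parent, []).append(folder)

    created = []
    for number, (parent, folders) in enumerate(groups.items(), start=1):
        # Hypothetical naming. mkdir fails if the subfolder already exists,
        # so an earlier backup is never overwritten.
        target = output / f"store-{number}"
        target.mkdir(parents=True)
        (target / "source-path.txt").write_text(str(parent), encoding="utf-8")
        for folder in folders:
            # copytree keeps file modification times by default.
            shutil.copytree(folder, target / folder.name)
        created.append(target)
    return created
```

Pass the expanded `%LOCALAPPDATA%\Microsoft\Office` path as `office`. If a file
can't be copied, `copytree` raises an error, so treat that backup as incomplete
and run it again into a new output folder.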

The listing also shows `.blob` folders, and names that end in `.bak` if
these steps were run before. Compare the `.indexeddb.leveldb` folders and
any folders named exactly `https_pivot.claude.ai_0`: the earlier store is
the one last written just before the history stopped appearing. If it is
a folder named exactly `https_pivot.claude.ai_0`, these steps can't
restore it, so stop here.
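
The comparison can be sketched as a ranking of the stores last written before
the history disappeared. This read-only sketch assumes Python 3.9 or later and
that the user can give an approximate time for that. The name
`rank_candidates` and its `stopped` parameter are hypothetical.

```python
from datetime import datetime
from pathlib import Path

PREFIX = "https_pivot.claude.ai_0"


def rank_candidates(
    webview2: Path, stopped: datetime
) -> list[tuple[datetime, Path, bool]]:
    """Hypothetical helper: list (last write, folder, restorable), newest first."""
    ranked = []
    for folder in webview2.rglob(PREFIX + "*"):
        older = folder.name.endswith(".indexeddb.leveldb")
        newer = folder.name == PREFIX
        # Skip files, .blob folders, and names that end in .bak.
        if not folder.is_dir() or not (older or newer):
            continue
        times = [f.stat().st_mtime for f in folder.rglob("*") if f.is_file()]
        # Assumption: the earlier store was not written after `stopped`.
        if times and max(times) <= stopped.timestamp():
            # Only a store in the older format can be restored.
            ranked.append((datetime.fromtimestamp(max(times)), folder, older))
    return sorted(ranked, reverse=True)
```

Treat the first entry as a hint to confirm against the listing. If its last
value is `False`, it is a store in the newer format.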

**2. Find the folder Office uses now**

Open only the affected Office app and the Claude pane, send a test
message, and with the pane still open run:

```powershell theme={null}
# Show the command lines of WebView2 processes that use Office's Wef\webview2 folder.
Get-CimInstance Win32_Process -Filter "Name='msedgewebview2.exe'" |
  Select-Object -ExpandProperty CommandLine |
  Select-String -SimpleMatch 'Wef\webview2'
```

The `--user-data-dir` value in the output is the folder in use. Its store
is in the `Default\IndexedDB` folder inside it. A store in the older format
is the `https_pivot.claude.ai_0.indexeddb.leveldb` folder, with attachments
in the matching `https_pivot.claude.ai_0.indexeddb.blob` folder. A store in
the newer format is the folder named exactly `https_pivot.claude.ai_0`.
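
The command lines are long, so it can help to extract the folder with a
script. This minimal sketch assumes Python 3.9 or later and that the switch
appears as `--user-data-dir=` followed by a quoted or unquoted path. The name
`indexeddb_folders` is hypothetical.

```python
import re
from pathlib import PureWindowsPath

# Assumption: the value is either "quoted" or runs to the next space.
SWITCH = re.compile(r'--user-data-dir=(?:"([^"]+)"|(\S+))')


def indexeddb_folders(command_lines: list[str]) -> list[str]:
    """Hypothetical helper: list each distinct Default\\IndexedDB path."""
    folders = set()
    for line in command_lines:
        match = SWITCH.search(line)
        if match:
            user_data = PureWindowsPath(match.group(1) or match.group(2))
            folders.add(str(user_data / "Default" / "IndexedDB"))
    return sorted(folders)
```

Pass each full command line as one string. If the result has more than one
path, check that only the affected Office app is open and run the PowerShell
command again.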

**3. Swap in the earlier store**

Close every Office app again. In that `Default\IndexedDB` folder, check
that no name ends in `.bak`. If one does, folders from an earlier swap are
still there: stop, and don't rename or copy anything.

Then add `.bak` to the name of each of these folders that exists:

* `https_pivot.claude.ai_0.indexeddb.leveldb`
* `https_pivot.claude.ai_0.indexeddb.blob`
* `https_pivot.claude.ai_0`

The last one holds a store in the newer format. If you copy the earlier
store's folders in beside it without renaming it, the WebView2 runtime can
delete that store the next time the Claude pane opens. Check that each rename
worked before you copy anything in. If one fails, remove `.bak` from the
folders you renamed in this step, and stop.

Then copy the earlier store's `.leveldb` and `.blob` folders into that
`Default\IndexedDB` folder under their original names.
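
The check, rename, and copy in this step can be sketched as one function. It
assumes Python 3.9 or later, that every Office app is closed, and that the
earlier store uses the folder names listed in this step. The name `swap_in` and
its parameters are hypothetical: `current` is the `Default\IndexedDB` folder in
use, and `earlier` is the folder that holds the earlier store.

```python
import shutil
from pathlib import Path

NEWER = "https_pivot.claude.ai_0"
LEVELDB = NEWER + ".indexeddb.leveldb"
BLOB = NEWER + ".indexeddb.blob"


def swap_in(current: Path, earlier: Path) -> None:
    """Hypothetical helper: set the current store aside, copy the earlier one in."""
    if current.resolve() == earlier.resolve():
        raise ValueError("The earlier store is already the one in use.")
    # Assumption: the earlier store uses the same folder names.
    if not (earlier / LEVELDB).is_dir():
        raise FileNotFoundError("No earlier store in the older format.")
    if any(entry.name.endswith(".bak") for entry in current.iterdir()):
        raise RuntimeError("Folders from an earlier swap are still there.")

    renamed = []
    try:
        for name in (LEVELDB, BLOB, NEWER):
            if (current / name).exists():
                (current / name).rename(current / (name + ".bak"))
                renamed.append(name)
    except OSError:
        # A rename failed: remove .bak from the ones renamed here, then stop.
        for name in renamed:
            (current / (name + ".bak")).rename(current / name)
        raise

    # Copy rather than move, so the earlier store's folders stay unchanged.
    for name in (LEVELDB, BLOB):
        if (earlier / name).is_dir():
            shutil.copytree(earlier / name, current / name)
```

All renames finish before the first copy starts. The sketch doesn't roll back
a failed copy, so in that case keep Office closed until the folders are in a
known state.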

Open the Office app and the Claude pane: the earlier skills and chats appear.
In a third-party platform deployment, some chats
[can stay unlisted](#restore-the-earlier-store-on-windows). Have the user
download the transcripts they need right away and, where the **Skills** menu
offers **Save to claude.ai**, save each uploaded skill there, because Office
can change the folder again after a later update.

While the swap is in place, the copied folders hold the earlier chats and
skills and everything the user creates from then on, and the renamed
folders hold the chats and skills created between the update and the swap.

### Undo the swap on Windows

Undoing the swap takes the earlier chats and skills out of the add-in again,
along with those the user created or changed while the earlier store was in
place. You can't always put that work back, so first have the user download the
transcripts they need and save each skill to claude.ai, where it stays.

Where the menu doesn't offer **Save to claude.ai**, the user can upload each
skill's original file again with **Upload skill**. A skill that Claude drafted
or that the user edited has no up-to-date file, so have the user copy its text
before the undo: in the **Skills** menu, hover over the skill and click the
pencil icon, **Edit skill**.

The menu offers none of these actions if your organization turns off skill
authoring, such as with `skills.authoring` in
[`disabled_features`](/docs/office-agents/third-party-platforms#admin-feature-controls)
or on the Enterprise Admin Console's Office Agents page. In that case, keep the
folders that you move below.

**1. Check for the renamed store**

Close every Office app and go to the `Default\IndexedDB` folder where you
renamed the folders. If it has neither
`https_pivot.claude.ai_0.indexeddb.leveldb.bak` nor
`https_pivot.claude.ai_0.bak`, stop, and don't move or rename anything.

**2. Move the swapped-in store out**

Create a folder on the same drive, outside the Office folder. Move into it
every folder whose name starts with `https_pivot.claude.ai_0` and doesn't
end in `.bak`, including any that appeared during the swap. If a move
fails, try it again, and don't continue until no such folder is left.

**3. Rename the folders back**

Remove `.bak` from the renamed folders. If a rename fails, try it again,
and don't move any more folders. Check that no name ends in `.bak` before
you open an Office app.
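
The three steps can be sketched as two functions, kept separate so that
retrying the renames never moves a folder. This sketch assumes Python 3.9 or
later, that every Office app is closed, and that `moved` is on the same drive
and outside the Office folder. The function and parameter names are
hypothetical.

```python
from pathlib import Path

PREFIX = "https_pivot.claude.ai_0"


def move_out(current: Path, moved: Path) -> None:
    """Hypothetical helper for steps 1 and 2."""
    markers = (PREFIX + ".indexeddb.leveldb.bak", PREFIX + ".bak")
    if not any((current / name).is_dir() for name in markers):
        raise RuntimeError("No renamed store found. Nothing was changed.")
    # Assumption: `moved` is on the same drive, so a rename acts as a move.
    moved.mkdir(parents=True, exist_ok=True)
    for folder in sorted(current.glob(PREFIX + "*")):
        if folder.is_dir() and not folder.name.endswith(".bak"):
            target = moved / folder.name
            if target.exists():
                raise FileExistsError(target)
            folder.rename(target)


def rename_back(current: Path) -> None:
    """Hypothetical helper for step 3. It never moves a folder out."""
    for folder in sorted(current.glob(PREFIX + "*.bak")):
        target = current / folder.name.removesuffix(".bak")
        if target.exists():
            raise FileExistsError(target)
        folder.rename(target)
    if any(entry.name.endswith(".bak") for entry in current.iterdir()):
        raise RuntimeError("A name still ends in .bak. Keep Office closed.")
```

Call `move_out` until it finishes without an error, then call `rename_back`.
Once `rename_back` has started, retry only `rename_back`: running `move_out`
again could move out a folder that was just renamed back.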

The moved folders hold a copy of the earlier store and the only copy of what the
user created during the swap. That includes chats, skills, connector tokens, and
Claude's memory notes. In Outlook, it also includes the learned writing style,
draft preferences, and scratchpad. A downloaded transcript isn't a backup of the
memory notes or those Outlook items.

[Treat the folders as a secret](#sign-in-and-credentials). Signing out doesn't
delete anything in them. Delete them only after the user confirms that they no
longer need anything in them.

If the moved folders include a `.leveldb` folder, you can put that store back.
Use that folder and any moved `.blob` folder as the earlier store, and follow
every step under
[Restore the earlier store on Windows](#restore-the-earlier-store-on-windows)
again, because Office can change its folder after an update.

A moved folder named exactly `https_pivot.claude.ai_0` holds a store in the
newer format, which those steps can't restore. Don't copy it in.

## Export a user's data before a device is rebuilt

The `claude-for-msft-365-install` plugin includes read-only export scripts for
macOS and Windows. They read Office's storage and write only to the folder you
name, and running them with no arguments reports what was found without copying
anything. See
[Deploy the add-in for your organization](/docs/office-agents/third-party-platforms#deploy-the-add-in-for-your-organization)
for installation, then run `/claude-for-msft-365-install:export-data`.

Export before any of the following:

* A device is rebuilt, reimaged, or handed to another person.
* Anyone clears the Office add-in cache on Windows. The storage sits inside the
  same `Wef` folder as the manifest cache, so deleting that folder destroys chat
  history along with the manifest.
* Roaming-profile or FSLogix cleanup runs against the user's profile.
* A browser policy such as `ClearBrowsingDataOnExit` is applied to the device.

The export doesn't cover Office on the web, on either platform, or new Outlook
on Windows. Have users of those apps
[save their skills, transcripts, Instructions, and Writing style text](#chat-history-and-skills-missing-after-a-microsoft-365-update-on-windows).

On macOS, the script skips `claude-mail-style` and `claude-chat-history-second`.
To keep them, close Office and also copy each app's storage folder, such as
`~/Library/Containers/com.microsoft.Outlook/Data/Library/WebKit/WebsiteData`.
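
A minimal sketch of that copy, assuming Python 3.9 or later, that Office is
closed, and that each app's container has the same layout as the Outlook path.
The name `copy_website_data` is hypothetical, and you supply the container
names.

```python
import shutil
from pathlib import Path

# Assumption: every app keeps its storage at this path inside its container.
STORAGE = Path("Data/Library/WebKit/WebsiteData")


def copy_website_data(
    containers: Path, apps: list[str], output: Path
) -> list[str]:
    """Hypothetical helper: copy each app's storage, return the apps not found."""
    missing = []
    for app in apps:
        source = containers / app / STORAGE
        if not source.is_dir():
            missing.append(app)
            continue
        # copytree creates parent folders and fails if the target exists.
        shutil.copytree(source, output / app / STORAGE.name, symlinks=True)
    return missing
```

For Outlook, pass `Path.home() / "Library" / "Containers"` and
`["com.microsoft.Outlook"]`. macOS may ask for permission before a script reads
another app's container. Check any app in the returned list by hand.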

On Windows, the script can miss a store and still finish without an error, and
it replaces an earlier export in the same folder. Before any of the events
listed above happens on a Windows device, follow these steps.

**1. Copy the stores in the Office folder**

Follow the "Back up and list the stores" step under
[Restore the earlier store on Windows](#restore-the-earlier-store-on-windows),
which copies every store in Office's `Wef\webview2` folder.

**2. Copy any folders that an undo moved out**

[Undoing a swap](#undo-the-swap-on-windows) moves a store out of the Office
folder. Search the drive for folder names that start with
`https_pivot.claude.ai_0`, and skip the Office folder and the output folder.
Copy each set you find into its own new subfolder of the output folder, and
note the path it came from.
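
The search can be sketched as a read-only walk that skips the folders you name.
It assumes Python 3.9 or later and treats matching folders that share a parent
as one set. The name `find_moved_sets` and its parameters are hypothetical.

```python
import os
from pathlib import Path

PREFIX = "https_pivot.claude.ai_0"


def find_moved_sets(
    drive: Path, skip: list[Path]
) -> tuple[dict[Path, list[str]], list[OSError]]:
    """Hypothetical helper: return (matches by parent folder, read errors)."""
    skipped = {path.resolve() for path in skip}
    found: dict[Path, list[str]] = {}
    errors: list[OSError] = []
    # os.walk ignores unreadable folders by default, so record them instead.
    for root, dirs, _files in os.walk(drive, onerror=errors.append):
        here = Path(root)
        matches = sorted(name for name in dirs if name.startswith(PREFIX))
        if matches:
            # Assumption: folders that share a parent belong to one set.
            found[here] = matches
        # Prune in place: don't enter matched folders or skipped folders.
        dirs[:] = [
            name
            for name in dirs
            if name not in matches and (here / name).resolve() not in skipped
        ]
    return found, errors
```

Pass the Office folder and the output folder in `skip`. Review the errors,
because a folder that couldn't be read wasn't searched. The matches may also
include folders that an undo didn't create, so check each path.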

On both Windows and macOS, keep the copies off the device and outside the user's
profile, and [treat them as a secret](#sign-in-and-credentials).

If the device is going to another person, confirm that the off-device copy holds
every folder you copied. Then delete any folders that an undo moved out, and the
output folder if it is on the device. The add-in's own storage stays until you
remove the user's operating system profile or wipe the device, and it
[can hold credentials](#sign-in-and-credentials).
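
One way to confirm the off-device copy before deleting anything is to compare
folder names and file hashes. This is a read-only sketch, assuming Python 3.9
or later and that the copy keeps the same folder layout. SHA-256 is a choice
made for this example, and the function names are hypothetical.

```python
import hashlib
from pathlib import Path


def fingerprint(root: Path) -> dict[str, str]:
    """Hypothetical helper: map each relative path to a hash or a folder marker."""
    result = {}
    for path in root.rglob("*"):
        key = path.relative_to(root).as_posix()
        if path.is_dir():
            result[key] = "folder"
        elif path.is_file():
            digest = hashlib.sha256()
            with path.open("rb") as handle:
                # Read in 1 MiB chunks so large files don't fill memory.
                for chunk in iter(lambda: handle.read(1 << 20), b""):
                    digest.update(chunk)
            result[key] = digest.hexdigest()
    return result


def missing_or_changed(source: Path, copy: Path) -> list[str]:
    """Hypothetical helper: list source paths that the copy lacks or alters."""
    if not source.is_dir():
        raise NotADirectoryError(source)
    # Assumption: the copy keeps the same layout as the source.
    copied = fingerprint(copy)
    return sorted(
        key for key, value in fingerprint(source).items() if copied.get(key) != value
    )
```

An empty result means that every folder and file under `source` has a matching
entry under `copy`. Extra files in the copy are ignored.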

## Related

The pages below cover the deployment and security topics that reference this
data.

* [Security, admin auditability, and analytics](/docs/office-agents/enterprise-readiness)
* [Use Claude for M365 with third-party platforms](/docs/office-agents/third-party-platforms)