# Use dictation in Claude for M365
Source: https://claude.com/docs/office-agents/dictation

Speak your prompts instead of typing them in Claude for Excel, PowerPoint, Word, and Outlook.

Dictation lets you speak prompts instead of typing them. Click the
microphone icon in the chat input, speak, and see your words appear in
the composer in real time.

> [!NOTE]
>
> Dictation requires the desktop version of Excel, PowerPoint, Word, or
> Outlook. It is not available in Office on the web because browser-hosted
> add-ins cannot access the microphone. On the web, use your operating
> system's built-in dictation or your Office application's dictation
> feature instead.
>
> Dictation is also available only for organizations using direct Claude
> authentication. It is not supported when Claude for M365 connects through
> a third-party platform such as Amazon Bedrock, Google Cloud Vertex AI,
> Microsoft Foundry, or an LLM gateway. See
> [Use Claude for M365 with third-party platforms](/docs/office-agents/third-party-platforms)
> for platform support details.
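
The two requirements in the note must both hold, which can be sketched as a single check. This is a minimal illustration only: the function `dictation_available` and its parameters are hypothetical names, not part of the add-in.

```python
# Desktop apps named in the note above.
SUPPORTED_APPS = {"excel", "powerpoint", "word", "outlook"}


def dictation_available(app: str, desktop: bool, direct_auth: bool) -> bool:
    """Hypothetical helper: True only when every requirement is met."""
    # desktop is False for Office on the web (no microphone access).
    # direct_auth is False for third-party platforms and LLM gateways.
    return app.lower() in SUPPORTED_APPS and desktop and direct_auth


print(dictation_available("Word", desktop=True, direct_auth=True))    # True
print(dictation_available("Word", desktop=False, direct_auth=True))   # False
print(dictation_available("Excel", desktop=True, direct_auth=False))  # False
```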

## Use dictation

**1. Start listening**

Click the microphone icon on the right side of the chat input. The
placeholder text changes to "Listening..." and the button is highlighted.

**2. Speak your prompt**

Words appear in the composer as you talk.

**3. Stop or send**

Click the microphone again to stop, or press Enter to stop and send
in one step.

To select a different microphone, hover over the microphone icon and
click the arrow that appears.
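
The three steps above can be modeled as a small state machine, which shows how clicking the microphone differs from pressing Enter. This is a sketch, not the add-in's code: the `Composer` class and its methods are hypothetical.

```python
class Composer:
    """Hypothetical model of the chat input during dictation."""

    def __init__(self) -> None:
        self.listening = False
        self.text = ""
        self.sent: list[str] = []

    def click_microphone(self) -> None:
        # Toggles listening on or off; the text stays in the composer.
        self.listening = not self.listening

    def hear(self, words: str) -> None:
        # Speech is added only while listening.
        if self.listening:
            self.text = f"{self.text} {words}".strip()

    def press_enter(self) -> None:
        # Stops listening and sends in one step.
        self.listening = False
        self.sent.append(self.text)


composer = Composer()
composer.click_microphone()     # 1. Start listening
composer.hear("Summarize")      # 2. Speak your prompt
composer.hear("this workbook")
composer.press_enter()          # 3. Stop and send
print(composer.sent)            # ['Summarize this workbook']
```

Calling `click_microphone()` instead of `press_enter()` in the last step would leave the text in the composer, unsent.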

## How it works

When you start dictating, the add-in streams your audio to Anthropic's
transcription service, the same infrastructure that powers dictation in
the Claude apps. The transcribed text appears in the composer in real
time.

Nothing is transcribed on your device; Anthropic's service does all of
the transcription. Audio is not retained afterward, and only the
resulting text remains in your composer.
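
The data flow can be pictured as a loop that sends audio out, receives text back, and keeps only the text. This is a conceptual sketch: `stream_dictation` and `fake_remote_transcribe` are hypothetical stand-ins rather than Anthropic's API.

```python
from collections.abc import Callable, Iterable, Iterator


def stream_dictation(
    audio_chunks: Iterable[bytes],
    transcribe: Callable[[bytes], str],
) -> Iterator[str]:
    """Hypothetical helper: yield the composer text after each chunk."""
    pieces: list[str] = []
    for chunk in audio_chunks:
        # Only the returned text is accumulated; the audio is never stored.
        pieces.append(transcribe(chunk))
        yield " ".join(pieces)


def fake_remote_transcribe(chunk: bytes) -> str:
    # Hypothetical stand-in for the remote service: the "audio" is just
    # UTF-8 text so the example runs offline.
    return chunk.decode("utf-8")


chunks = [b"Summarize", b"this", b"sheet"]
updates = list(stream_dictation(chunks, fake_remote_transcribe))
print(updates)  # ['Summarize', 'Summarize this', 'Summarize this sheet']
```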

## Why dictation is not available with third-party authentication

When it connects through a third-party platform, Claude for M365 does not
send prompts to Anthropic directly. Spoken audio is effectively a prompt,
and dictation would stream it to Anthropic, so dictation is not offered
in those setups. Use your operating system's built-in dictation or your
Office application's dictation feature instead.