# Security, admin auditability, and analytics
Source: https://claude.com/docs/office-agents/enterprise-readiness

Security architecture diagrams, OpenTelemetry audit, usage analytics, and spend tracking for enterprise admins deploying Claude for M365.

Enterprise administrators deploying Claude for Excel, PowerPoint, Word,
and Outlook can review the security architecture for their chosen deployment
mode and connect audit logs, usage analytics, and spend tracking to
existing enterprise tooling.

## Security architecture

The Trust Center publishes architecture diagrams that show how user
prompts, document content, and responses flow between the Office
add-ins, Claude, and your infrastructure. Review the diagram that
matches your deployment mode before rollout.

* **Anthropic first-party**: users sign in with their Claude accounts
  and requests go directly to Claude. See the
  [first-party architecture overview](https://trust.anthropic.com/resources?s=e3n7pvyjnxjyahmdmqujcx&name=claude-for-excel,-powerpoint,-word:-architecture-overview-%28anthropic-first-party%29).
* **Third-party platforms**: requests route through Amazon Bedrock, Google
  Cloud Vertex AI, Microsoft Foundry, or an LLM gateway. The companion
  third-party architecture diagram is listed alongside the first-party
  one in the [Trust Center resources](https://trust.anthropic.com/resources?s=e3n7pvyjnxjyahmdmqujcx);
  filter for "Claude for Excel, PowerPoint, Word".
  [Use Claude for M365 with third-party platforms](/docs/office-agents/third-party-platforms)
  has per-mode request-flow diagrams for the [LLM gateway](/docs/office-agents/third-party-platforms#llm-gateway)
  and [Bedrock, Vertex AI, or Foundry direct](/docs/office-agents/third-party-platforms#bedrock-vertex-ai-or-foundry-direct)
  paths, plus deployment guidance.

## Audit and observability

Forward Claude for M365 activity to your existing observability stack with
a custom OpenTelemetry collector endpoint. When a custom collector is
configured, spans are exported to that endpoint without the allowlist
filter that applies to Anthropic's own collector, and include the audit
trail: session identifiers, surface, tool inputs and outputs, prompt
content, and document references. Treat the endpoint as containing
prompt and document content when scoping access controls and retention.
If an administrator-managed settings document delivers the collector, as
in Claude for Government, the collector receives only the content
categories that document selects. See
[What the collector receives](/docs/office-agents/opentelemetry#what-the-collector-receives)
for details.

Connector tool names are recorded as `mcp_tool` on spans and on the
`office_agent.*` log records. The text of Claude's chat replies is not
included unless a settings document selects it.
The `tool.input` attribute on a tool span records what Claude passed to
that tool, such as a drafted email, a script, or the words of a web
search, up to the attribute size cap. A few kinds of tool call have no
tool span, as the
[span reference](/docs/office-agents/opentelemetry#span-reference) describes.
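
For an audit review, you might pull `tool.input` out of the spans your
collector stores. This is a minimal sketch, assuming the spans are saved
in the OTLP JSON encoding and that `tool.input` arrives as a string
attribute. The function name, span names, and sample values are
hypothetical.

```python
import json


def tool_inputs(otlp_json: str) -> list[tuple[str, str]]:
    """Return (span name, tool.input) for each span that carries tool.input."""
    found = []
    payload = json.loads(otlp_json)
    # OTLP JSON nests spans as resourceSpans -> scopeSpans -> spans.
    for resource_spans in payload.get("resourceSpans", []):
        for scope_spans in resource_spans.get("scopeSpans", []):
            for span in scope_spans.get("spans", []):
                for attr in span.get("attributes", []):
                    if attr.get("key") != "tool.input":
                        continue
                    # Assumption: the attribute is a string value.
                    value = attr.get("value", {}).get("stringValue", "")
                    found.append((span.get("name", ""), value))
    return found


# Hypothetical payload: one span with tool.input and one without.
sample = json.dumps({"resourceSpans": [{"scopeSpans": [{"spans": [
    {"name": "example_tool_span", "attributes": [
        {"key": "tool.input", "value": {"stringValue": "quarterly revenue"}},
    ]},
    {"name": "example_other_span", "attributes": []},
]}]}]})

print(tool_inputs(sample))
```

The sketch keeps each value as raw text because an input that hits the
attribute size cap may be incomplete. The result is also not a full count
of tool calls, since some calls have no tool span.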

Spans sent to Anthropic's own collector are always allowlist-filtered to
strip sensitive attributes. Once the add-in has loaded a custom
collector's settings, it sends spans only to that collector. For a
collector set in the Claude admin console, traces and diagnostic logs
take Anthropic's filtered path in two cases: before the collector's
settings have loaded, and after a read of those settings fails, until a
later read succeeds. See
[Claude Enterprise organizations](/docs/office-agents/opentelemetry#claude-enterprise-organizations)
for details.

If the add-in refuses a custom collector's address, as
[Address format](/docs/office-agents/opentelemetry#address-format) describes, it
sends no traces or logs to either that collector or Anthropic.
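
The routing rules for a collector set in the Claude admin console can be
modeled as a small decision function. This is a sketch for reasoning
about audit gaps, not the add-in's code. All names are hypothetical.

```python
from enum import Enum


class Destination(Enum):
    CUSTOM = "custom collector, no allowlist filter"
    ANTHROPIC = "Anthropic's collector, allowlist-filtered"
    NOWHERE = "no traces or logs are sent"


def destination(
    settings_loaded: bool, last_read_failed: bool, address_refused: bool
) -> Destination:
    """Hypothetical model of routing for an admin-console collector."""
    # Once a refused address has loaded, no traces or logs go to either
    # collector until a corrected address takes effect.
    if settings_loaded and address_refused:
        return Destination.NOWHERE
    # Before the first load, or after a failed read, use the filtered path.
    if not settings_loaded or last_read_failed:
        return Destination.ANTHROPIC
    return Destination.CUSTOM


print(destination(True, False, False).value)
```

Only one branch reaches your collector, so activity in the other two
states does not appear in your audit trail.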

The add-in exports its telemetry from each user's browser: the taskpane
at `https://pivot.claude.ai` posts directly to the custom collector
endpoint. Every export is therefore a cross-origin request, and the
endpoint must support CORS. It must answer the `OPTIONS` preflight
with `Access-Control-Allow-Origin` covering `https://pivot.claude.ai`
and `Access-Control-Allow-Headers` covering `Content-Type` plus any
headers you configure for the export, such as `Authorization`. It must
also return the same `Access-Control-Allow-Origin` header on the `POST`
response. The [CORS requirements for an LLM gateway](/docs/office-agents/third-party-platforms#cors-requirements)
describe the same browser behavior in more detail.
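
You can test an endpoint before rollout by sending a preflight like the
one a browser would send. This is a minimal sketch: the function names
are hypothetical, and it accepts a `*` origin, as the CORS requirements
for an LLM gateway do. It checks only the preflight, not the `POST`
response.

```python
import urllib.error
import urllib.request

ORIGIN = "https://pivot.claude.ai"


def preflight_problems(
    status: int, headers: dict[str, str], needed: list[str]
) -> list[str]:
    """List reasons a browser would likely reject this preflight response."""
    lower = {name.lower(): value for name, value in headers.items()}
    problems = []
    if not 200 <= status < 300:
        problems.append(f"preflight returned HTTP {status}")
    # Accept the exact origin or "*".
    if lower.get("access-control-allow-origin") not in (ORIGIN, "*"):
        problems.append(f"Access-Control-Allow-Origin does not cover {ORIGIN}")
    raw = lower.get("access-control-allow-headers", "")
    allowed = {name.strip().lower() for name in raw.split(",")}
    for name in needed:
        key = name.lower()
        # The Fetch standard excludes Authorization from the "*" wildcard.
        wildcard_ok = "*" in allowed and key != "authorization"
        if key not in allowed and not wildcard_ok:
            problems.append(f"Access-Control-Allow-Headers is missing {name}")
    return problems


def check_endpoint(url: str, needed: list[str]) -> list[str]:
    """Send an OPTIONS preflight to url and return any problems found."""
    request = urllib.request.Request(url, method="OPTIONS", headers={
        "Origin": ORIGIN,
        "Access-Control-Request-Method": "POST",
        "Access-Control-Request-Headers": ",".join(
            sorted(name.lower() for name in needed)
        ),
    })
    try:
        with urllib.request.urlopen(request, timeout=10) as response:
            status, headers = response.status, dict(response.headers.items())
    except urllib.error.HTTPError as error:
        # Error statuses still carry headers worth inspecting.
        status, headers = error.code, dict(error.headers.items())
    return preflight_problems(status, headers, needed)
```

For example, call
`check_endpoint("https://otel.example.com/v1/traces", ["Content-Type"])`
with your own URL in place of the hypothetical one, and add any headers
you configure for the export. An empty list means the preflight passed
these checks.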

Managed OTLP ingest endpoints such as Grafana Cloud are designed for
server-to-server export and generally do not answer browser CORS
preflights, so the browser blocks the export before it sends any
authentication header. Point the collector endpoint at an OpenTelemetry
Collector that you run, configure the `cors` block on its OTLP HTTP
receiver, and have the collector forward to your backend. The collector
makes the authenticated call to your backend, so no credential needs to
appear in the export headers, which reach every signed-in user's
browser.
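
One possible shape for that collector is sketched here as a script that
prints the configuration as JSON, which the Collector's YAML loader can
read. The listen address, certificate paths, backend URL, and
`BACKEND_AUTH` variable are hypothetical. Check the component and key
names against the Collector version you run.

```python
import json


def collector_config(backend_url: str) -> dict:
    """Build a browser-facing OTLP HTTP receiver that forwards to a backend."""
    pipeline = {"receivers": ["otlp"], "exporters": ["otlphttp"]}
    return {
        "receivers": {"otlp": {"protocols": {"http": {
            "endpoint": "0.0.0.0:4318",  # Assumption: default OTLP HTTP port.
            "cors": {
                "allowed_origins": ["https://pivot.claude.ai"],
                "allowed_headers": ["Content-Type"],
            },
            # Hypothetical paths. Omit this block if a proxy terminates TLS.
            "tls": {
                "cert_file": "/etc/otelcol/tls.crt",
                "key_file": "/etc/otelcol/tls.key",
            },
        }}}},
        "exporters": {"otlphttp": {
            "endpoint": backend_url,
            # The Collector expands this hypothetical variable at startup,
            # so the credential stays on the server.
            "headers": {"Authorization": "${env:BACKEND_AUTH}"},
        }},
        "service": {"pipelines": {"traces": pipeline, "logs": pipeline}},
    }


# Hypothetical backend URL.
print(json.dumps(collector_config("https://otlp.backend.example.com"), indent=2))
```

Save the output to a file and pass it to the Collector with `--config`.
CORS constrains only browsers, so restrict who can reach the receiver
with separate network or access controls.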

See [Configure a custom OpenTelemetry collector](/docs/office-agents/opentelemetry)
for the configuration keys, endpoint requirements, and full span reference.

> [!NOTE]
>
> The usage analytics and spend tracking sections below apply when users
> sign in with their Claude accounts directly. When connecting through a
> third-party platform such as Amazon Bedrock, Google Cloud Vertex AI,
> Microsoft Foundry, or an LLM gateway, usage and spend are tracked through
> your cloud provider's billing console and your gateway's logging instead.

## Usage analytics

Pull Claude for M365 usage into your own BI or reporting pipeline through
the Claude Enterprise Analytics API. The API exposes per-user,
per-surface, and per-organization aggregates.

See the [Claude Enterprise Analytics API reference guide](https://support.claude.com/en/articles/13703965-claude-enterprise-analytics-api-reference-guide)
for endpoints, request shapes, and aggregation windows.
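
After you fetch aggregates from the API, a reporting pipeline usually
needs to load them without double-counting repeated pulls. This minimal
sketch does not call the API. The table, the field names (`day`,
`user_id`, `surface`, `usage`), and the daily per-user, per-surface
grain are hypothetical; map them to the shapes in the reference guide.

```python
import sqlite3


def load_usage(db: sqlite3.Connection, records: list[dict]) -> None:
    """Upsert aggregates so that reloading a window replaces earlier rows."""
    # Hypothetical schema: one row per day, user, and surface.
    db.execute(
        "CREATE TABLE IF NOT EXISTS usage_daily ("
        "day TEXT, user_id TEXT, surface TEXT, usage INTEGER, "
        "PRIMARY KEY (day, user_id, surface))"
    )
    db.executemany(
        "INSERT OR REPLACE INTO usage_daily "
        "VALUES (:day, :user_id, :surface, :usage)",
        records,
    )
    db.commit()


db = sqlite3.connect(":memory:")
# Made-up record for illustration only.
batch = [{"day": "2025-01-01", "user_id": "u1", "surface": "excel", "usage": 3}]
load_usage(db, batch)
load_usage(db, batch)  # The second load replaces the row instead of adding one.
print(db.execute("SELECT COUNT(*) FROM usage_daily").fetchone()[0])
```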

## Spend tracking

Download CSV exports of Team and Enterprise plan usage from the usage
analytics dashboard in your admin console. Exports include per-seat
and per-surface spend, making them suitable for chargeback and
financial reconciliation.

See [View usage analytics for Team and Enterprise plans](https://support.claude.com/en/articles/12883420-view-usage-analytics-for-team-and-enterprise-plans)
for the steps to generate and download a report.
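
For chargeback, you might total an export by cost center and product.
This is a minimal sketch. Each row of the spend report is one person's
usage of one model, with fields that include the user's email, the
product, and net spend (`total_net_spend_usd`). The Office Agents
product aggregates usage from the Excel, PowerPoint, and Word add-ins.
The cost-center mapping and the sample amounts are hypothetical; take
the email and product column names from the header row of your download.

```python
import csv
import io
from collections import defaultdict
from decimal import Decimal


def chargeback(
    export_csv: str,
    cost_centers: dict[str, str],
    email_column: str,
    product_column: str,
) -> dict[tuple[str, str], Decimal]:
    """Sum net spend by (cost center, product)."""
    totals: defaultdict[tuple[str, str], Decimal] = defaultdict(Decimal)
    for row in csv.DictReader(io.StringIO(export_csv)):
        # Keep unmapped users visible so totals still reconcile.
        center = cost_centers.get(row[email_column], "unassigned")
        totals[(center, row[product_column])] += Decimal(
            row["total_net_spend_usd"]
        )
    return dict(totals)


# Made-up rows for illustration only; EMAIL_COLUMN and PRODUCT_COLUMN
# are placeholders for the header names in your download.
sample_csv = (
    "EMAIL_COLUMN,PRODUCT_COLUMN,total_net_spend_usd\n"
    "a@example.com,Office Agents,1.10\n"
    "b@example.com,Office Agents,2.20\n"
    "c@example.com,Chat,0.50\n"
)
centers = {"a@example.com": "finance", "b@example.com": "finance"}
print(chargeback(sample_csv, centers, "EMAIL_COLUMN", "PRODUCT_COLUMN"))
```

`Decimal` avoids the rounding drift that binary floats introduce when
summing currency amounts.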

## Related

The pages below cover data storage and retention, deployment paths, and
plugins relevant to enterprise admins.

* [Data storage and retention](/docs/office-agents/data-storage)
* [Use Claude for M365 with third-party platforms](/docs/office-agents/third-party-platforms)
* [Install financial services plugins for Cowork](/docs/office-agents/fsi-plugins)