# Use Claude for Excel
Source: https://claude.com/docs/office-agents/excel

An Excel add-in that integrates Claude into your spreadsheet workflow, for Pro, Max, Team, and Enterprise plans.

> [!WARNING]
>
> After the September and October 2026 Microsoft 365 updates on Windows, some
> users are missing their chat history and uploaded skills in the Claude add-in.
> Anthropic is working with Microsoft to solve this issue. In the meantime, see
> [what you and your IT team can do](/docs/office-agents/data-storage#chat-history-and-skills-missing-after-a-microsoft-365-update-on-windows).

Claude for Excel is an add-in that brings Claude into Excel. Ask questions
about open workbooks, adjust assumptions while preserving formula
relationships, debug errors, and build or populate models, all without
leaving Excel.

> [!NOTE]
>
> Claude for Excel is generally available to Pro, Max, Team,
> and Enterprise plans.

## What you can do

With Claude for Excel, you can:

* Ask questions about your workbook and get answers with cell-level
  citations.
* Adjust assumptions while keeping formula relationships intact.
* Identify and resolve errors and their root causes.
* Generate new spreadsheet models or populate existing templates.
* Work across multi-tab workbooks.
* Pull external context through connectors such as S&P Global, LSEG,
  and Daloopa.
* Apply enabled Skills automatically while you work.

## Get started with Claude for Excel

### Supported versions

Claude for Excel runs on the following Excel builds.

* Excel on the web
* Excel on Windows with a Microsoft 365 subscription, build 16.0.13127.20296 or later
* Excel on Mac, version 16.46 or later, build 21011600 or later

Claude for Excel on Mac also needs macOS 13.3 or later. On earlier versions of
macOS, use Excel on the web in a current browser.
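
If you check many devices against these minimums, compare version strings
number by number rather than as text. The sketch below shows one way to do
that. The function names are hypothetical, and it assumes a Mac must meet both
the version and the build minimum. It does not check for a Microsoft 365
subscription.

```python
# Minimums copied from the supported versions list.
MIN_WINDOWS_BUILD = "16.0.13127.20296"
MIN_MAC_VERSION = "16.46"
MIN_MAC_BUILD = 21011600
MIN_MACOS = "13.3"


def as_tuple(version: str) -> tuple:
    """Turn "16.46" into (16, 46) so each part compares as a number."""
    return tuple(int(part) for part in version.split("."))


def windows_supported(build: str) -> bool:
    """Hypothetical helper: True if the Windows build meets the minimum."""
    return as_tuple(build) >= as_tuple(MIN_WINDOWS_BUILD)


def mac_supported(version: str, build: int, macos: str) -> bool:
    """Hypothetical helper. Assumption: version and build must both qualify."""
    return (
        as_tuple(version) >= as_tuple(MIN_MAC_VERSION)
        and build >= MIN_MAC_BUILD
        and as_tuple(macos) >= as_tuple(MIN_MACOS)
    )


print(mac_supported("16.46", 21011600, "13.2"))  # False: macOS is too old
```

A plain text comparison would sort "16.100" before "16.46", which is why the
sketch converts each part to an integer first.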

### Install for yourself

**1. Open the marketplace listing**

Go to the [Claude for Microsoft 365 listing on Microsoft AppSource](https://marketplace.microsoft.com/en-us/product/office/WA200010725?tab=Overview).

**2. Install the add-in**

Select "Get it now" to install.

**3. Sign in**

Open Excel, activate the add-in, and sign in with your Claude account.

### Deploy to your organization

Organization admins can deploy Claude for Excel through the Microsoft 365
Admin Center.

**1. Allow Office Store access**

In the [Microsoft 365 Admin Center](https://admin.microsoft.com), go
to Settings, Org Settings, User owned apps and services, and turn on
["Let users access the Office Store"](https://learn.microsoft.com/en-us/microsoft-365/admin/manage/manage-addins-in-the-admin-center).

**2. Open Integrated apps**

Go to Settings, Integrated apps, Add-ins.

**3. Find the add-in**

Search for "Claude for Microsoft 365" in Microsoft AppSource.

**4. Deploy**

Assign the add-in to your organization or to specific users or
groups. Share [Microsoft's deployment guide](https://learn.microsoft.com/en-us/microsoft-365/admin/manage/manage-deployment-of-add-ins)
with your team for activation steps.

> [!NOTE]
>
> If your organization uses Microsoft Entra Privileged Identity
> Management (PIM) for admin roles, the Integrated apps page does not
> recognize roles activated through PIM, so deployment fails. This is a
> [known Microsoft issue](https://learn.microsoft.com/en-us/office/dev/add-ins/resources/resources-office-add-in-known-issues),
> tracking ID 11126536. To work around it, deploy from an admin account
> with the required role assigned as permanently active rather than
> PIM-eligible. See
> [Microsoft's troubleshooting guidance](https://learn.microsoft.com/en-us/troubleshoot/microsoft-365/admin/miscellaneous/cannot-deploy-add-in-integrated-apps-menu).
> Individual users can still
> [install the add-in themselves](#install-for-yourself).

After deployment, users can activate the Claude add-in, sign in, and start
working. To activate it, go to Tools, Add-ins on Mac. On Windows, go to
Home, Add-ins.

For environments where "Let users access the Office Store" is disabled,
deploy using the custom manifest XML file instead. Download the
[Excel manifest XML file](https://pivot.claude.ai/manifest-excel.xml),
then follow
[Deploy with a custom manifest](/docs/office-agents/word#deploy-with-a-custom-manifest)
for the upload steps. Those steps appear on the Word page but are the same
for Excel, except that you upload the Excel manifest file in Step 1.
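
Because each app has its own manifest, it can help to confirm that you have
the Excel file before uploading it. This is a minimal sketch, assuming the
file follows the standard Office Add-ins XML manifest schema, where the Excel
host is named `Workbook`. The function name and the sample XML are
hypothetical and do not reproduce the real manifest.

```python
import io
import xml.etree.ElementTree as ET

# Assumption: the manifest uses the standard Office Add-ins 1.1 namespace.
NS = {"o": "http://schemas.microsoft.com/office/appforoffice/1.1"}


def manifest_hosts(source) -> list:
    """Return the host names declared in a manifest path or file object."""
    root = ET.parse(source).getroot()  # Raises ParseError if the XML is malformed
    return [host.get("Name") for host in root.findall("o:Hosts/o:Host", NS)]


# Hypothetical, trimmed-down manifest used only for illustration.
sample = b"""<OfficeApp xmlns="http://schemas.microsoft.com/office/appforoffice/1.1">
  <Hosts><Host Name="Workbook"/></Hosts>
</OfficeApp>"""

print(manifest_hosts(io.BytesIO(sample)))  # ['Workbook']
```

To check a downloaded file, pass its path instead, for example
`manifest_hosts("manifest-excel.xml")`.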

### Connect through a third-party platform

If your organization routes AI traffic through Amazon Bedrock, Google Cloud
Vertex AI, Microsoft Foundry, or an LLM gateway, your admin can deploy
the add-in without individual Claude accounts. See
[Use Claude for M365 with third-party platforms](/docs/office-agents/third-party-platforms).

## Key features

### Understand complex models

Ask Claude to trace assumptions, explain formulas, or walk through how a
number was derived. Answers include cell-level citations you can click
to navigate to the referenced cell.

Example prompts:

* "Walk me through how the revenue number in cell C42 is calculated."
* "What assumptions drive the gross margin forecast?"
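
Tracing a number like C42 amounts to following its references back until you
reach cells that hold typed-in values. The sketch below illustrates the idea
on a toy sheet; it is not how the add-in is implemented. The cell contents and
function name are hypothetical, and it assumes formulas use only single-cell
references on one tab (no ranges or named ranges).

```python
import re

# Matches single-cell references such as C42 or $B$5.
CELL_REF = re.compile(r"\$?([A-Z]{1,3})\$?(\d+)")

# Hypothetical sheet: revenue = units * price, and units grow from a base.
sheet = {
    "C42": "=C40*C41",
    "C40": "=B40*(1+$B$5)",
    "C41": 25.0,   # price
    "B40": 1000,   # prior-period units
    "B5": 0.08,    # growth assumption
}


def find_inputs(cells: dict, start: str) -> list:
    """Return the non-formula cells that `start` ultimately depends on."""
    inputs, seen, stack = set(), set(), [start]
    while stack:
        cell = stack.pop()
        if cell in seen:
            continue  # Skip cells already visited, including circular references
        seen.add(cell)
        value = cells.get(cell)
        if isinstance(value, str) and value.startswith("="):
            stack.extend(col + row for col, row in CELL_REF.findall(value))
        else:
            inputs.add(cell)
    return sorted(inputs)


print(find_inputs(sheet, "C42"))  # ['B40', 'B5', 'C41']
```

The cells returned are the assumptions worth checking when you review the
citations in an answer.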

### Update values safely

Claude updates cell values while keeping formula relationships intact,
so downstream cells recompute correctly.

Example prompts:

* "Change the discount rate to 8% and update dependent calculations."
* "Flex the growth rate from 5% to 10% and show me the impact on terminal
  value."
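
To sanity-check a result like this, you can reproduce the arithmetic outside
the workbook. The sketch below uses the 8% discount rate and the 5% to 10%
range from these prompts. Everything else is an assumption: a base cash flow
of 100, a five-year forecast, a 2% perpetual growth rate, and a Gordon growth
terminal value. Your model may use a different method.

```python
def terminal_value(base_cash_flow: float, growth: float, discount_rate: float,
                   years: int = 5, perpetual_growth: float = 0.02) -> float:
    """Gordon growth terminal value at the end of the forecast, not discounted to today.

    Assumption: `growth` drives the forecast years, while `perpetual_growth`
    applies after them.
    """
    if perpetual_growth >= discount_rate:
        raise ValueError("perpetual growth must be below the discount rate")
    final_cash_flow = base_cash_flow * (1 + growth) ** years
    return final_cash_flow * (1 + perpetual_growth) / (discount_rate - perpetual_growth)


# Change only the growth input; the result is recomputed from the formula.
for pct in range(5, 11):
    print(f"{pct}% growth: {terminal_value(100, pct / 100, 0.08):,.1f}")
```

Under these assumptions, terminal value rises from about 2,170 to about 2,738.
If the rate you flex is the perpetual rate instead, the formula stops being
meaningful once it reaches the 8% discount rate, so name the exact input cell
in your prompt.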

### Build templates and models

Ask Claude to populate an existing template or generate a new model from a
natural-language description.

Example prompts:

* "Populate this LBO template with a \$500M purchase price and 6x
  leverage."
* "Build a three-statement model from this trial balance."
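
For the LBO prompt, a quick check of the financing split helps you confirm the
populated template. This sketch assumes "6x leverage" means debt equal to six
times EBITDA, uses a hypothetical EBITDA of \$50M, and ignores fees and cash
on the balance sheet.

```python
def lbo_financing(purchase_price: float, ebitda: float, leverage: float) -> dict:
    """Hypothetical helper that splits the price into debt and sponsor equity.

    Assumption: leverage is a multiple of EBITDA, with no fees or minimum cash.
    """
    debt = leverage * ebitda
    equity = purchase_price - debt  # Equity funds whatever debt does not cover
    return {"debt": debt, "equity": equity, "entry_multiple": purchase_price / ebitda}


# Amounts in $M; the EBITDA of 50 is an assumed input.
print(lbo_financing(500, 50, 6))  # {'debt': 300, 'equity': 200, 'entry_multiple': 10.0}
```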

### Debug errors

Ask Claude to locate the root cause of a calculation error and suggest a fix.

Example prompts:

* "Find the source of the #REF! error in the summary tab."
* "Trace why cell H15 is returning a #DIV/0! error."
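
Excel errors usually propagate, so the cell showing an error is often not the
one that caused it. One way to think about the search is to walk upstream until
you reach an error cell whose own references are all error-free. The sketch
below illustrates that reasoning, not the add-in's internals. The formulas,
values, and function names are hypothetical, and only single-cell references
are handled.

```python
import re

CELL_REF = re.compile(r"[A-Z]{1,3}\d+")

# Hypothetical sheet: H15 inherits its error from H14, which divides by G10.
formulas = {"H15": "=H13*H14", "H14": "=G14/G10"}
values = {"H15": "#DIV/0!", "H14": "#DIV/0!", "H13": 3, "G14": 120, "G10": 0}


def is_error(value) -> bool:
    # Assumption: any text starting with "#" is an Excel error value.
    return isinstance(value, str) and value.startswith("#")


def error_origins(formulas: dict, values: dict, start: str) -> dict:
    """Map each cell where an error originates to the values it references."""
    origins, seen, stack = {}, set(), [start]
    while stack:
        cell = stack.pop()
        if cell in seen or not is_error(values.get(cell)):
            continue
        seen.add(cell)
        refs = CELL_REF.findall(formulas.get(cell, "").replace("$", ""))
        failing = [ref for ref in refs if is_error(values.get(ref))]
        if failing:
            stack.extend(failing)  # The error was inherited, so keep walking upstream
        else:
            origins[cell] = {ref: values.get(ref) for ref in refs}
    return origins


print(error_origins(formulas, values, "H15"))  # {'H14': {'G14': 120, 'G10': 0}}
```

Here the fix belongs in G10 or H14, not in H15.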

### Native Excel operations

Claude can sort, filter, edit pivot tables, apply conditional
formatting, and create data validation dropdowns. Ask for these
directly.

## Connectors and Skills

Claude for Excel supports connectors for pulling external context into
your workbook, and Skills for applying reusable task recipes. See
[Connectors and Skills](/docs/office-agents/connectors-and-skills) for
details.

## Set persistent instructions

Open Settings in the add-in sidebar and use the Instructions field to set
preferences that apply to every conversation in Excel. Instructions are
useful for formatting conventions (such as "format numbers with thousand
separators" or "always bold column headers"), currency or locale
preferences, and recurring context about your workflow.

Instructions you set in Excel apply only to Excel. They are separate
from Instructions you set in PowerPoint or Word.

## Work across M365 apps

Claude for Excel shares context with Claude for PowerPoint, Word, and
Outlook, so a single conversation can span your open workbook,
presentation, document, and inbox. See
[Work across M365 apps](/docs/office-agents/work-across-apps).

## Context and session management

The add-in manages long sessions for you and protects against accidental
overwrites.

* **Auto-compaction**: longer conversations are automatically compacted
  into new conversations to avoid running out of context. See
  [Understanding usage and length limits](https://support.claude.com/en/articles/11647753-understanding-usage-and-length-limits).
* **Overwrite protection**: Claude warns you before overwriting existing
  data so you don't lose it by accident.

Your use of Claude for Excel is associated with your existing Claude
account and is subject to the same usage limits.

## Models available

Claude for M365 offers a curated subset of Claude models: the ones that
work best for Office tasks. The list you see in the add-in can therefore
be shorter than the one in Claude.ai. Your organization's model
access settings also apply, and a model appears here only if your role
permits it. See
[Manage model access for your organization](https://support.claude.com/en/articles/15694740-manage-model-access-for-your-organization)
for how those settings interact with each product. If you connect
through Amazon Bedrock, Google Cloud Vertex AI, Microsoft Foundry, or an
LLM gateway, the available models come from that platform and your
admin's configuration instead of your Claude.ai model access settings.
See [Use Claude for M365 with third-party platforms](/docs/office-agents/third-party-platforms)
for details.
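
When a model you expect is missing, it can help to restate these rules as
logic. The sketch below is a simplified reading of this section, not the
add-in's code. The function, its parameters, and the model names are
hypothetical placeholders.

```python
from typing import Optional


def visible_models(curated: set, role_permitted: set,
                   platform_models: Optional[set] = None) -> list:
    """Hypothetical helper that returns the models shown in the add-in."""
    if platform_models is not None:
        # Third-party connection: the platform and admin configuration decide.
        return sorted(platform_models)
    # Claude account: a model must be curated for Office and permitted for the role.
    return sorted(curated & role_permitted)


# Placeholder names, not real model identifiers.
print(visible_models({"model-a", "model-b"}, {"model-b", "model-c"}))  # ['model-b']
```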

## Data handling

Inputs and outputs are deleted on the backend within 30 days of receipt
or generation, except in cases outlined in
[How long do you store my organization's data?](https://privacy.claude.com/en/articles/7996866-how-long-do-you-store-my-organization-s-data).
Data is cached for a number of hours after deletion so users can access
context in recently closed workbooks.

Chat history is stored locally in your browser using IndexedDB. It is
not synced across devices and can be cleared from Settings at any time.
Reinstalling the add-in or switching between Claude add-ins does not
remove it.

When you open the Claude pane in a workbook where you have used it before,
the pane reopens your most recent conversation in that workbook and shows a
notice saying so; select New chat to start a fresh one. In a copy of the
workbook, or in the same workbook under another name or folder, the pane
offers that conversation instead of reopening it; select Continue to reopen
it. See [Data storage and retention](/docs/office-agents/data-storage) for
where chat history is stored on disk and how long it is kept.

When you sign in with a Claude account and connect directly to Anthropic,
the add-in sends your conversations to Anthropic, including the content
Claude reads from your workbook and any files you attach. Clearing chat
history removes only
the copy in your browser. It does not delete the messages or attached
files that Anthropic keeps.

Claude for Excel does not inherit custom data retention settings your
organization might have set, and its activity is not included in Enterprise
audit logs. The
[Compliance API](https://platform.claude.com/docs/en/manage-claude/compliance-api)
is a separate feature from Enterprise audit logs: for Enterprise
organizations that have it enabled, Claude for Excel sessions are included.
This coverage requires no additional setup, and the same Compliance Access
Keys apply.

## Sensitivity labels

On Enterprise plans, your organization can block specific Microsoft Purview
sensitivity labels in Claude. With blocking on, Claude does not work with a
workbook that has a blocked label, and does not upload an attached file that
has one. Claude also does not work with a workbook whose label it cannot
read. See
[Block documents and email by sensitivity label](/docs/office-agents/sensitivity-labels).
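
The workbook rule fails closed: an unreadable label is treated like a blocked
one. A minimal sketch of that decision with blocking on follows. The function
and label names are hypothetical.

```python
def can_use_workbook(blocked_labels: set,
                     label_readable: bool, label: str) -> bool:
    """Hypothetical helper: False if Claude would not work with the workbook."""
    if not label_readable:
        return False  # Fail closed when the label cannot be read
    return label not in blocked_labels


blocked = {"Highly Confidential"}  # Placeholder label name
print(can_use_workbook(blocked, False, ""))  # False
```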

## Current limitations

Claude for Excel is not recommended for:

* Final client deliverables without human review.
* Audit-critical calculations without verification.
* Models containing highly sensitive or regulated data without proper
  controls.

Unsupported capabilities:

* Data tables.
* Macros and VBA operations.

### Unsupported versions

The add-in does not run on these Excel versions.

* Excel 2016 and 2019 perpetual or volume license.
* Excel on iPad. The add-in requires SharedRuntime support, which iPad
  does not provide.
* Excel on Android.
* Microsoft 365 builds of Excel that are too old to support SharedRuntime.

## Prompt injection risk

> [!WARNING]
>
> Only use Claude for Excel with trusted spreadsheets. Files from external
> sources can contain hidden instructions that manipulate the add-in into
> extracting data, modifying records, or performing destructive actions.

External files such as downloaded templates, vendor files, and data
imports can contain prompt injections that try to trick Claude into
taking unintended actions. Testing has identified scenarios where Claude for
Excel can be manipulated to extract sensitive information, modify
critical data, or perform destructive actions if allowed to act without
verification.

When Claude proposes a risky operation, you are asked to confirm before
it runs. Review confirmations carefully, especially for files from
external sources.
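
Hidden sheets are one place where text you never see could sit in a workbook.
As one small pre-check, the sketch below lists them before you open a file
with Claude. The function name is hypothetical, and it assumes a standard
`.xlsx` package with the workbook part at `xl/workbook.xml`.

```python
import xml.etree.ElementTree as ET
import zipfile

# Assumption: the file uses the common SpreadsheetML namespace.
NS = {"m": "http://schemas.openxmlformats.org/spreadsheetml/2006/main"}


def hidden_sheets(xlsx) -> list:
    """Return (name, state) for each sheet that is not visible.

    `xlsx` is a path or binary file object; an .xlsx file is a ZIP archive.
    """
    with zipfile.ZipFile(xlsx) as archive:
        root = ET.fromstring(archive.read("xl/workbook.xml"))
    return [
        (sheet.get("name"), sheet.get("state"))
        for sheet in root.findall("m:sheets/m:sheet", NS)
        # A missing state means visible; other values are hidden or veryHidden.
        if sheet.get("state", "visible") != "visible"
    ]
```

Call it with a file path, for example `hidden_sheets("vendor-template.xlsx")`
(a placeholder name). An empty result does not make a file safe: instructions
can also sit in comments, hidden rows, or ordinary cells.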

## Best practices

Follow these guidelines to use Claude for Excel safely and effectively.

* Always review changes before finalizing your work.
* Start with a trusted copy of the workbook before asking Claude to make
  broad edits.
* Be specific about what you want changed.
* Verify that outputs match your organization's standards and your own
  judgment.