# Install financial services plugins for Cowork
Source: https://claude.com/docs/office-agents/fsi-plugins

Add the open-source financial services plugin set to Cowork for workflows such as financial modeling, equity research, investment banking, and private equity.

The plugins are open source and extend Cowork with specialized
capabilities for each of these workflows. They also work in Claude Code.

The plugins live in a
[public GitHub repository](https://github.com/anthropics/financial-services)
that you can add as a marketplace in Cowork.

## What's included

The repository contains a core plugin and several add-on plugins that
build on it.

| Plugin | What it does |
| - | - |
| Financial analysis (core) | Build comparable company analyses, discounted cash flow (DCF) models, leveraged buyout (LBO) models, and 3-statement financials. Includes all shared Model Context Protocol (MCP) connectors for financial data providers. Install this first. |
| Investment banking | Draft confidential information memoranda (CIMs), teasers, and process letters. Build buyer lists, run merger models, and create strip profiles. |
| Equity research | Write earnings updates and initiating coverage reports. Track catalysts and screen for new ideas. |
| Private equity | Source and screen deals, run due diligence checklists, draft investment committee (IC) memos, and monitor portfolio company KPIs. |

The repository also includes partner-built plugins from LSEG and S&P
Global, which bring their financial data and analytics directly into
Cowork.

## Add the marketplace

**1. Open Cowork**

Open the Claude Desktop app and select the Cowork tab in the mode
selector.

**2. Open the plugin browser**

Select "Customize" in the left sidebar, then "Browse plugins".

**3. Add the marketplace**

Select "Personal", click the "+" button, then select "Add
marketplace from GitHub". Enter the repository URL:
`https://github.com/anthropics/financial-services`

After you add the repository, the financial services plugins appear in
your marketplace.
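To preview what the marketplace offers before adding it, you can inspect
a local clone of the repository. This is a minimal sketch, assuming each
plugin keeps a manifest at `.claude-plugin/plugin.json` with a `name`
field. That layout is an assumption to check against the repository, and
`list_plugins` is a hypothetical helper.

```python
import json
from pathlib import Path


def list_plugins(repo_root):
    """Hypothetical helper: return sorted plugin names found in a local clone."""
    names = []
    for manifest in Path(repo_root).rglob("plugin.json"):
        # Assumption: manifests live in a directory named .claude-plugin.
        if manifest.parent.name != ".claude-plugin":
            continue
        data = json.loads(manifest.read_text(encoding="utf-8"))
        # Fall back to the plugin's directory name if "name" is absent.
        names.append(data.get("name", manifest.parent.parent.name))
    return sorted(names)
```

For example, call `list_plugins("financial-services")` from the directory
that contains your clone.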

## Install plugins

**1. Browse the marketplace**

From your plugin marketplace, browse the available financial
services plugins.

**2. Install the core first**

Install the financial analysis plugin first. It provides shared
tools and data connectors that the other plugins use.

**3. Install workflow add-ons**

Install any additional plugins that match your workflow needs.

Plugins activate automatically once installed. Skills are applied when
they are relevant to your request, and you can also invoke them manually
during a Cowork session by typing `/` or clicking the "+" button.
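If you keep a setup checklist for your team, the ordering rule in the
steps above can be sketched as follows: the core plugin always comes
first, followed by the chosen add-ons. The plugin identifiers and the
`install_order` helper are hypothetical, and the sketch only computes an
order rather than installing anything.

```python
# Hypothetical identifier for the financial analysis core plugin.
CORE = "financial-analysis"


def install_order(selected):
    """Hypothetical helper: put the core first, then unique add-ons in the given order."""
    # dict.fromkeys drops duplicates while preserving order.
    addons = [name for name in dict.fromkeys(selected) if name != CORE]
    return [CORE, *addons]


# The add-on identifiers below are also hypothetical.
print(install_order(["equity-research", "private-equity"]))
# prints ['financial-analysis', 'equity-research', 'private-equity']
```

The core is included even when it isn't selected, because the add-ons
rely on its shared tools and connectors.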

## Available Skills

> [!WARNING]
>
> AI-generated financial analysis should always be reviewed by a
> qualified professional before being used in decision-making.

After installation, you can invoke Skills such as the following. Replace
each bracketed placeholder with your own value.

| Skill | What it does |
| - | - |
| `/comps [company]` | Run a comparable company analysis. |
| `/dcf [company]` | Build a DCF valuation model. |
| `/earnings [company] [quarter]` | Generate a post-earnings update report. |
| `/one-pager [company]` | Create a one-page company profile. |
| `/ic-memo [project name]` | Draft an investment committee memo. |
| `/source [criteria]` | Source deals that match the given criteria. |
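One way to support that review is to recompute a headline number
independently. This sketch shows a textbook DCF with end-of-year
discounting and a Gordon growth terminal value. It is not the method the
`/dcf` Skill uses, which may differ; the function name and inputs are
illustrative assumptions.

```python
def dcf_value(cash_flows, discount_rate, terminal_growth):
    """Hypothetical cross-check: present value of forecast cash flows plus terminal value."""
    if discount_rate <= terminal_growth:
        raise ValueError("discount_rate must exceed terminal_growth")
    # Assumption: each cash flow arrives at the end of its year.
    pv_forecast = sum(
        cf / (1 + discount_rate) ** year
        for year, cf in enumerate(cash_flows, start=1)
    )
    # Gordon growth terminal value, measured at the end of the final forecast year.
    terminal = cash_flows[-1] * (1 + terminal_growth) / (discount_rate - terminal_growth)
    return pv_forecast + terminal / (1 + discount_rate) ** len(cash_flows)


# Illustrative inputs: a flat 100 per year at 10% equals a perpetuity of 100 / 0.10.
print(round(dcf_value([100, 100, 100], 0.10, 0.0), 2))  # prints 1000.0
```

A large gap between this figure and the generated model usually points to
a differing convention, such as mid-year discounting or an exit multiple,
that is worth confirming.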

## MCP connectors

The financial analysis core plugin includes connectors for third-party
financial data providers, including Daloopa, Morningstar, S&P Global,
FactSet, Moody's, MT Newswires, Aiera, LSEG, PitchBook, Chronograph, and
Egnyte.

> [!NOTE]
>
> Access to these connectors may require a separate subscription or API
> key from the respective provider. Contact your data provider for
> details.
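For connectors that use an API key, a quick check can show which
credentials are still unset. This is a minimal sketch, assuming
connectors are declared under an `mcpServers` key in a JSON file and
reference secrets as `${VAR}`. The server name, URL, variable name, and
`missing_env_vars` helper are all hypothetical.

```python
import json
import os
import re


def missing_env_vars(config_text, environ=None):
    """Hypothetical helper: map each connector to its unset ${VAR} references."""
    environ = os.environ if environ is None else environ
    # Assumption: connectors are declared under "mcpServers".
    servers = json.loads(config_text).get("mcpServers", {})
    missing = {}
    for name, settings in servers.items():
        # Serialize the settings so nested values are searched too.
        referenced = set(re.findall(r"\$\{(\w+)\}", json.dumps(settings)))
        unset = sorted(var for var in referenced if var not in environ)
        if unset:
            missing[name] = unset
    return missing


# Hypothetical connector entry, not one shipped with the plugin.
sample = json.dumps({"mcpServers": {"example-data": {
    "url": "https://mcp.example.com",
    "headers": {"Authorization": "Bearer ${EXAMPLE_API_KEY}"},
}}})
print(missing_env_vars(sample, environ={}))
# prints {'example-data': ['EXAMPLE_API_KEY']}
```

A connector that authenticates some other way, such as an interactive
sign-in, won't appear in the result.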

## Customize plugins for your firm

These plugins are starting points. Each plugin is a set of Markdown and
JSON files, so customizing it requires no code or infrastructure. Edit
the plugin files directly to match your firm's workflows.

* Add your firm's terminology, processes, and formatting standards to
  skill files.
* Swap or add MCP connectors to point at your specific data providers.
* Adjust workflow instructions to reflect how your team does analysis.
* Use `/ppt-template` to teach Claude your firm's branded PowerPoint
  layouts.
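A text editor is enough for these changes, but a short script can apply
the first two consistently across several plugins. This sketch assumes
connectors live under an `mcpServers` key in a JSON file, that a remote
connector is described by `type` and `url` fields, and that skill files
are Markdown. Both helper functions and the heading text are hypothetical.

```python
import json
from pathlib import Path


def append_firm_terms(skill_path, terms):
    """Hypothetical helper: append a terminology section to a Markdown skill file."""
    lines = ["", "## Firm terminology", ""]
    lines += [f"- **{term}**: {meaning}" for term, meaning in terms.items()]
    with open(skill_path, "a", encoding="utf-8") as skill_file:
        skill_file.write("\n".join(lines) + "\n")


def set_connector(config_path, name, url):
    """Hypothetical helper: add a connector, or replace one with the same name."""
    path = Path(config_path)
    config = json.loads(path.read_text(encoding="utf-8")) if path.exists() else {}
    # Assumption: "mcpServers", "type", and "url" match the plugin's schema.
    config.setdefault("mcpServers", {})[name] = {"type": "http", "url": url}
    path.write_text(json.dumps(config, indent=2) + "\n", encoding="utf-8")
```

`set_connector` leaves other connectors untouched, so reusing an existing
name swaps that provider and a new name adds one.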

## Learn more

See the [Cowork and plugins for finance](https://claude.com/blog/cowork-plugins-finance)
blog post for background on how the plugins were designed.