# Configure a custom OpenTelemetry collector
Source: https://claude.com/docs/office-agents/opentelemetry

Route the Claude for M365 audit trail, including prompts, tool inputs and outputs, and document references, to an OpenTelemetry collector you operate.

Route audit telemetry from Claude for Excel, PowerPoint, Word,
and Outlook to your own OpenTelemetry (OTEL) collector. This gives you
control over retention and encryption and lets you feed the data into a
SIEM or observability platform.

This capability is available to Claude Enterprise organizations and to
direct-provider deployments on Amazon Bedrock, Google Cloud Vertex AI,
Microsoft Foundry, or an LLM gateway.

## What the collector receives

When a custom collector is configured, the add-in sends trace data for
every user turn. Each turn produces a tree of spans covering the prompt,
model calls, tool executions, and context compaction. Each uploaded file
has a span of its own, outside that tree.

Each span is sent when it ends. The prompt is on the turn's root span,
`agent.query`, which ends when the turn ends: when Claude finishes, the
user presses Stop, an error ends the turn, or the user starts a new chat.
A prompt therefore reaches the collector at the end of its turn.

If the task pane closes or reloads before then, the add-in ends the
turn's open spans with an error status and sends them, the prompt's span
first. Delivery is best effort:

* Some Office apps close the task pane without notifying the add-in.
  Nothing is sent then.
* Browsers limit the requests sent as a task pane closes to 64 KB in
  total. A span or log record that does not fit is not sent. A prompt
  can pass that limit by itself if you raise the
  [attribute size cap](#attribute-size-cap).
* The `agent.subagent_stream` span of a model call that a tool makes and
  the `file.upload` span of an upload in progress are not ended, so they
  are not sent.
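The following sketch shows why a raised cap matters for the 64 KB limit:
the cap counts characters, but the limit counts bytes. It assumes 64 KB
means 65,536 bytes and measures only the prompt attribute as UTF-8 JSON,
so a real request is somewhat larger. The function name is hypothetical.

```python
import json

# Assumption: "64 KB" is 65,536 bytes, shared by all requests sent at close.
CLOSE_BUDGET_BYTES = 64 * 1024


def prompt_fits_close_budget(prompt: str) -> bool:
    """Return True if the prompt attribute alone fits the close-time budget."""
    # Measure the attribute as UTF-8 JSON, ignoring the rest of the request.
    body = json.dumps({"user.message": prompt}, ensure_ascii=False)
    return len(body.encode("utf-8")) <= CLOSE_BUDGET_BYTES
```

A 32,000-character prompt in ASCII fits, but the same length in a script
that takes three bytes per character comes to about 96,000 bytes and
does not.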

For the setups described under [Set up the collector](#set-up-the-collector),
all span attributes are included. They carry user-generated content:
prompt text, tool inputs and outputs, and document URLs. They do not
include assistant response text. The allowlist filter that strips
sensitive attributes from telemetry sent to Anthropic does not run on
telemetry sent to your collector.

On spans, tool names are still normalized: MCP connector tool names are
recorded as the literal `mcp_tool` rather than the connector-specific
name, and any other name that is not one of the add-in's own tools is
recorded as `unknown_tool`.

Your organization owns the collected data. When you scope access
controls and retention, treat the endpoint as containing prompt,
document, mailbox, and calendar content.
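A minimal sketch of the tool name normalization, useful when you write
queries against spans. It recognizes connector tools by the
`mcp__<server>__<tool>` form that diagnostic log records use, and its
list of the add-in's own tools holds only names this page mentions. The
function name is hypothetical.

```python
# An incomplete list, only tools named on this page.
OWN_TOOLS = {
    "get_cell_ranges",
    "execute_office_js",
    "delegate_slides",
    "explain_edits",
    "store_blob",
    "present_draft_email",
    "present_draft_event",
    "set_appointment_recurrence",
    "update_writing_style",
    "update_instructions",
    "update_setting",
}


def span_tool_name(name: str) -> str:
    """Return the tool name as it would likely appear on a span."""
    if name in OWN_TOOLS:
        return name
    # Diagnostic log records show connector tools as mcp__<server>__<tool>.
    if name.startswith("mcp__"):
        return "mcp_tool"
    return "unknown_tool"
```

Because every connector tool collapses to `mcp_tool`, the tool name on a
span cannot tell you which connector ran.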

When the collector is instead delivered by an administrator-managed
settings document, such as the one Claude for Government delivers, the
add-in follows that document: it includes only the content categories
the administrator selected, sends log records for prompts, model calls,
and tool calls to `{your_url}/v1/logs`, and sends the spans only while
the administrator has turned traces on.

One of those categories is Claude's responses. When it is selected, the
reply is recorded as `response` on each model call's span and sent as
its own log record, `office_agent.assistant_response`.

Each turn's spans and log records also name the signed-in member as
`user.email` and `user.account_uuid`. With a Claude for Government
sign-in, they name the organization as `organization.id`. The exception
is a model call that Claude makes while running a tool, which is
reported with the model and token counts only.

The add-in sends these log records to such a collector:

| Log record | Sent for |
| - | - |
| `office_agent.user_prompt` | Each prompt, when its turn ends |
| `office_agent.api_request` | Each model call that completes |
| `office_agent.api_error` | Each model call that is refused, fails, is cut off, or that the user stops |
| `office_agent.assistant_response` | Each completed model call whose reply contains text, when the Claude's responses category is selected |
| `office_agent.tool_result` | Each tool call that the add-in records as an `agent.tool_execution` span, whether or not traces are turned on |

Auxiliary model calls the add-in makes for itself, such as context
compaction (the `agent.compaction` span), the short progress headline
shown while Claude works, and connection checks, yield no log record.

Every record except `office_agent.assistant_response` carries
`event.name`, `duration_ms`, and the attributes of the span it reports,
as listed in the [span reference](#span-reference), minus tool output
and the reply text. `office_agent.assistant_response` carries
`event.name`, the reply as `response`, its length as `response_chars`,
`model`, `request_id`, and the same surface, session, member, and
organization attributes as its model call.
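The rule for every record except `office_agent.assistant_response` can
be sketched as a function from span attributes to the attributes you can
expect on the log record. The tool output and the reply text are the
`tool.output` and `response` attributes. The function name is hypothetical.

```python
# These two keys hold the tool output and the reply text.
LEFT_OFF_LOG_RECORDS = {"tool.output", "response"}


def expected_log_attributes(event_name: str, duration_ms: int, span_attrs: dict) -> dict:
    """Return the attributes expected on the log record for one span."""
    # Copy the span's attributes, without tool output and reply text.
    attrs = {k: v for k, v in span_attrs.items() if k not in LEFT_OFF_LOG_RECORDS}
    attrs["event.name"] = event_name
    attrs["duration_ms"] = duration_ms
    return attrs
```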

In Claude for Outlook, tool inputs and outputs can hold mail and
calendar content, including the names, email addresses, and messages of
people other than the user.

Tool outputs can include:

* Emails, attachments, and calendar entries that Claude reads with a
  tool, with the names and email addresses of senders, recipients, and
  attendees.
* Other people's free and busy times, when Claude looks for a meeting
  time. If a person's calendar sharing lets the user see that person's
  meeting titles, the collector can receive those titles as well.

Tool inputs can include:

* The emails Claude drafts: the body, and any recipients and subject
  Claude sets.
* The meeting invitations Claude drafts, with their title, attendees,
  time, location, and body.
* Notes Claude saves to its scratchpad, which the add-in keeps on the
  user's device for later conversations. These notes can name other
  people and give their email addresses.

A tool input is recorded when the tool starts and sent when the tool's
span ends, so it reaches the collector even if the user then declines a
change the tool asks to make, or never sends the draft. If the pane
closes while the tool is still running, the add-in tries to send the
span, as [What the collector receives](#what-the-collector-receives)
describes. That span and its log record have no `tool.success`.
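A minimal sketch that finds tool spans with no `tool.success`, which may
be calls cut short by a closing task pane. It assumes spans are already
flattened into dictionaries with `name` and `attributes` keys. That
shape and the function name are hypothetical.

```python
def tool_spans_without_result(spans: list) -> list:
    """Return tool spans that carry no tool.success attribute."""
    # Assumption: each span is {"name": str, "attributes": dict}.
    return [
        span
        for span in spans
        if span["name"] == "agent.tool_execution"
        and "tool.success" not in span["attributes"]
    ]
```

The check tests whether the key is present, not its value, so a call
that finished with `tool.success` set to false is not returned.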

Without Microsoft Graph consent, the add-in's own tools read the email
or event the user has open. With
[Microsoft Graph consent](/docs/office-agents/outlook#grant-microsoft-graph-consent),
they can read mail and calendar entries from anywhere in the user's own
mailbox and calendar, and look up other people's free and busy times.

A collector delivered by an administrator-managed settings document
receives tool inputs only if the administrator selected the content
category for tool inputs. It receives tool outputs only if the
administrator selected the category for tool outputs and turned traces
on.
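The two conditions can be sketched as a small function that lists the
tool content such a collector can receive. The function and parameter
names are hypothetical and stand for the administrator's choices.

```python
def tool_content_received(inputs_selected: bool, outputs_selected: bool, traces_on: bool) -> set:
    """Return the kinds of tool content a managed collector can receive."""
    received = set()
    # Tool inputs depend on their category only.
    if inputs_selected:
        received.add("inputs")
    # Tool outputs need their category and traces turned on.
    if outputs_selected and traces_on:
        received.add("outputs")
    return received
```

Tool outputs need traces because log records leave them out.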

In every add-in, tool inputs include the words of a web search and the
full address of a web page that Claude fetches, when that call has a
tool span. The [span reference](#span-reference) lists the calls that
have no tool span.

The address includes any query string, and leaves out a user name, a
password, and the part after `#`. The values of the query parameters
`AWSAccessKeyId`, `Signature`, `sig`, `X-Goog-Signature`,
`X-Amz-Signature`, `X-Amz-Credential`, and `X-Amz-Security-Token`, in any
mix of upper and lower case, are replaced by `REDACTED`. The first four
are the ones that OpenTelemetry's URL convention lists. An address
carried as a parameter's value, as in a link that a mail filter has
rewritten, is treated the same way, one level deep. Every other
parameter, other tokens and keys included, is recorded as written. Text
that is not an `http` or `https` address is not recorded.

Web search runs with a Claude account sign-in and on the third-party
platform connections that
[Differences from signing in with a Claude account](/docs/office-agents/third-party-platforms#differences-from-signing-in-with-a-claude-account)
lists. Web fetch runs only with a Claude account sign-in.
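A minimal sketch of the address rules, to help you predict what a
fetched URL looks like in your collector. It is not the add-in's code:
it re-encodes the query string with Python's URL functions, so the
percent-encoding may differ from what the add-in records. The function
name is hypothetical.

```python
from typing import Optional
from urllib.parse import parse_qsl, urlencode, urlsplit, urlunsplit

# Parameter names are compared in lower case.
REDACTED_PARAMS = {
    name.lower()
    for name in (
        "AWSAccessKeyId", "Signature", "sig", "X-Goog-Signature",
        "X-Amz-Signature", "X-Amz-Credential", "X-Amz-Security-Token",
    )
}


def recorded_address(url: str, depth: int = 1) -> Optional[str]:
    """Return the address as it might be recorded, or None if it is not http(s)."""
    try:
        parts = urlsplit(url)
    except ValueError:
        return None
    if parts.scheme not in ("http", "https") or not parts.netloc:
        return None
    host = parts.netloc.rpartition("@")[2]  # drop user name and password
    pairs = []
    for key, value in parse_qsl(parts.query, keep_blank_values=True):
        if key.lower() in REDACTED_PARAMS:
            value = "REDACTED"
        elif depth > 0:
            # Clean a nested address, one level deep; keep other values.
            value = recorded_address(value, depth - 1) or value
        pairs.append((key, value))
    # Assumption: re-encoding stands in for the add-in's own formatting.
    # The empty last field drops the part after "#".
    return urlunsplit((parts.scheme, host, parts.path, urlencode(pairs), ""))
```

A parameter outside the list, such as `token`, keeps its value, so
collected addresses can still hold secrets.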

The tool output of a web search holds the number of results and the
API's error code, or `ok`. The tool output of a web fetch holds that
code, the host of the address, and the length of the page's data in
characters, which for a PDF is the length of its base64 text. Neither
holds the search results or the page's text.

Code that Claude runs with the code execution tool is recorded as that
tool's input, and what the code prints as that tool's output, each up to
the attribute size cap. An address that the code fetches can appear in
either, and the fetch can have a tool span of its own.

Metrics are not sent to custom collectors. The `office_agent.*` counter
namespace routes to Anthropic only. Token usage is the only counter that
also appears in the spans, as the `office_agent.token.usage` event
described under [Span events](#span-events).

Telemetry is sent over OTLP/HTTP to `{your_url}/v1/traces`, and the log
records above to `{your_url}/v1/logs`. gRPC is not supported because of
Office WebView constraints.

Every custom collector, however it is configured, also receives the
add-in's own diagnostic log records at `{your_url}/v1/logs`. This
includes a collector whose settings document turns traces off. Unlike
the records in the table above, these carry no `event.name`.
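Because both kinds of record arrive at `/v1/logs`, the presence of
`event.name` is one way to tell them apart. This sketch assumes an
OTLP/JSON logs payload and that `event.name` arrives as an attribute; it
also checks the OTLP `eventName` field in case it arrives there. The
function name is hypothetical.

```python
def split_log_records(payload: dict) -> tuple:
    """Split an OTLP/JSON logs payload into (audit, diagnostic) records."""
    audit, diagnostic = [], []
    for resource_logs in payload.get("resourceLogs", []):
        for scope_logs in resource_logs.get("scopeLogs", []):
            for record in scope_logs.get("logRecords", []):
                keys = {attr["key"] for attr in record.get("attributes", [])}
                # Assumption: event.name is an attribute or the eventName field.
                named = "event.name" in keys or bool(record.get("eventName"))
                (audit if named else diagnostic).append(record)
    return audit, diagnostic
```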

The add-in sends a diagnostic record when it logs a warning or an error.
The body of the record is a fixed message from the add-in's code, not
text from the conversation, the document, or an error message. For
example, a tool call that fails in the main conversation sends a record
whose body is `tool_execution_failed`.

Diagnostic records are not a count of failures:

* A tool call that fails in a way the add-in expects, such as a change
  the user declined or a tool a policy blocked, sends no
  `tool_execution_failed` record. Some policy refusals send a record of
  their own.
* When a script that Claude wrote for `execute_office_js` throws an
  error or Office rejects one of its calls, the add-in sends a record
  for about one in a hundred of those failures.
* A script that times out or that the add-in refuses to run sends a
  record each time.
* A PowerPoint slide worker's failed tool call sends no
  `tool_execution_failed` record.

A diagnostic record can carry these attributes, in addition to the
[resource attributes](#resource-attributes):

| Attribute | Description |
| - | - |
| `component` | Part of the add-in that logged the record |
| `tool_name` | Tool the record is about, when there is one. Unlike on spans, a connector tool appears as `mcp__<server>__<tool>`, not as `mcp_tool` |
| `error_type`, `tool_error_type` | The add-in's error category and, for a tool, its failure class |
| `exception.type` | The error's name, usually its class name |
| `error_code` | Error code from Office or from the failed request, when there is one |
| `http_status` | Status of a failed HTTP request, when there is one |
| `stack_frames` | Up to three stack frames, each a function name, a script file or URL, and a line number, without the error message. By default the add-in cuts each URL down to its scheme, host, port, and path |
| `code_position`, `code_positions`, `react.component_positions` | On a `pane_crash` record, where in the add-in's own script files an uncaught error happened, each as a file name, line, and column. [Data storage](/docs/office-agents/data-storage) says when the add-in sends crash log records |
| `ms_since_page_load`, `script_sandbox_locked_down`, `top_level_commits_in_task`, `react.component_stack_state` | On a `pane_crash` record for the add-in's error page, numbers and fixed values that describe the add-in's state |
| `reason`, `outcome`, `kind`, `attempts`, `count`, `cap` | Values that add detail to some messages, usually a fixed code or a count. A few hold a short phrase from the add-in's code. The `reason` of a settings document the add-in could not read can quote a value from that document |
| `session_id` | Same value as `session.id` on spans |
| `surface`, `vendor` | Same values as `agent.surface` and `agent.vendor` on spans |
| `office.platform`, `office.host_detail` | The Office platform and, in Outlook, the Outlook client, when the add-in recorded them |

If an administrator-managed settings document delivers the collector and
does not select tool inputs (the `toolDetails` category), the collector
receives these records in a reduced form. The add-in replaces the server
and tool parts of each connector tool name with hashes, so one tool
always has the same value, and adds a `body.length` attribute that holds
the length of the message.

## Endpoint requirements

The add-in exports telemetry from each user's browser: the taskpane at
`https://pivot.claude.ai` posts directly to your collector, so every
export is a cross-origin request. The endpoint must:

* Answer the `OPTIONS` preflight with `Access-Control-Allow-Origin`
  covering `https://pivot.claude.ai` and `Access-Control-Allow-Headers`
  covering `Content-Type` plus any headers you configure, such as
  `Authorization`.
* Return the same `Access-Control-Allow-Origin` header on the `POST`
  response.
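A minimal sketch that sends the preflight a browser would send and checks
the first requirement. It assumes you configure an `Authorization`
header, and it follows the Fetch standard, in which a `*` in
`Access-Control-Allow-Headers` does not cover `Authorization`. The
function names are hypothetical.

```python
import urllib.request

ORIGIN = "https://pivot.claude.ai"
# Assumption: otlp_headers sets Authorization; add any other headers you use.
NEEDED_HEADERS = ("content-type", "authorization")


def send_preflight(base_url: str) -> dict:
    """Send an OPTIONS preflight to the traces path and return its headers."""
    request = urllib.request.Request(
        base_url + "/v1/traces",
        method="OPTIONS",
        headers={
            "Origin": ORIGIN,
            "Access-Control-Request-Method": "POST",
            "Access-Control-Request-Headers": ",".join(NEEDED_HEADERS),
        },
    )
    with urllib.request.urlopen(request, timeout=10) as response:
        return dict(response.headers.items())


def preflight_problems(headers: dict) -> list:
    """List the CORS requirements that a preflight response misses."""
    lower = {key.lower(): value for key, value in headers.items()}
    problems = []
    if lower.get("access-control-allow-origin") not in (ORIGIN, "*"):
        problems.append("origin not allowed")
    allowed = {
        name.strip().lower()
        for name in lower.get("access-control-allow-headers", "").split(",")
    }
    for name in NEEDED_HEADERS:
        # A wildcard covers every header except Authorization.
        covered = name in allowed or ("*" in allowed and name != "authorization")
        if not covered:
            problems.append(f"header not allowed: {name}")
    return problems
```

Call `preflight_problems(send_preflight(url))` with your collector's base
URL. An empty list covers the preflight only, so check the `POST`
response and `/v1/logs` as well.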

Managed OTLP ingest endpoints such as Grafana Cloud are built for
server-to-server export and generally do not answer browser CORS
preflights. Point the add-in at an OpenTelemetry Collector you run,
configure the `cors` block on its OTLP HTTP receiver, and have that
collector forward to your backend. The collector makes the authenticated
call to your backend, so no credential needs to appear in export headers
that reach every signed-in user's browser.
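One possible collector configuration for this setup, generated as JSON,
which the collector's YAML parser also accepts. The certificate paths,
backend URL, and `BACKEND_TOKEN` variable are hypothetical, and the
component names assume a collector release that provides the `otlp`
receiver and `otlphttp` exporter. Check them against your version.

```python
import json

config = {
    "receivers": {
        "otlp": {
            "protocols": {
                "http": {
                    "endpoint": "0.0.0.0:4318",
                    # Hypothetical certificate paths.
                    "tls": {
                        "cert_file": "/etc/otel/tls.crt",
                        "key_file": "/etc/otel/tls.key",
                    },
                    # Answer preflights from the add-in's origin.
                    "cors": {
                        "allowed_origins": ["https://pivot.claude.ai"],
                        "allowed_headers": ["Content-Type", "Authorization"],
                    },
                }
            }
        }
    },
    "exporters": {
        "otlphttp": {
            # Hypothetical backend; the collector expands ${env:...} itself.
            "endpoint": "https://backend.example.com/otlp",
            "headers": {"Authorization": "Bearer ${env:BACKEND_TOKEN}"},
        }
    },
    "service": {
        "pipelines": {
            # The add-in sends traces and logs, but no metrics.
            signal: {"receivers": ["otlp"], "exporters": ["otlphttp"]}
            for signal in ("traces", "logs")
        }
    },
}

print(json.dumps(config, indent=2))
```

The backend token stays in the collector's environment and never reaches
a browser. This sketch does not authenticate incoming requests.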

### Address format

Set `otlp_endpoint` to the collector's base URL: a full URL that starts
with `https://` and does not end in `/v1/traces`. The add-in appends
`/v1/traces` for spans and `/v1/logs` for log records.

Browsers block requests from the add-in to most `http://` addresses. Some
browsers allow the user's own machine, such as `localhost`, and others do
not.

Browsers can also refuse requests from the add-in, which is served from
the public internet, to a host whose address is in a private IP range,
such as `10.0.0.0/8`. A collector there may receive nothing, and the
add-in shows no message in the task pane. Confirm in the browser's
developer tools that exports arrive. If they do not, put the collector,
or a relay to it, at a public IP address. A firewall can still limit who
reaches that address, and the collector or relay should require the
authentication header that you set with `otlp_headers`.

The add-in refuses an address that has any of these faults:

* It is not a valid URL. A space in or just after the host name makes it
  invalid.
* It uses a scheme other than `https://` or `http://`. This happens when a host
  name and port leave out `https://`: the browser reads the host name as the
  scheme.
* It contains a user name or password. If your collector needs credentials,
  send them in `otlp_headers`.
* It leads to the add-in's own server. This happens when an address leaves out
  `https://`, or has a stray space after `https:`.
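A minimal sketch for checking an address before you deploy it. It uses
Python's URL parser, which differs from a browser's, so it is stricter
on purpose: it rejects any whitespace, and it also flags the
`/v1/traces` suffix. The function name and messages are hypothetical.

```python
from urllib.parse import urlsplit


def endpoint_faults(address: str) -> list:
    """List likely faults in an otlp_endpoint value."""
    # Assumption: rejecting all whitespace is a safe, stricter check.
    if any(char.isspace() for char in address):
        return ["contains whitespace"]
    try:
        parts = urlsplit(address)
        _ = parts.port  # raises ValueError for an invalid port
    except ValueError:
        return ["not a valid URL"]
    if parts.scheme not in ("https", "http") or not parts.hostname:
        return ["does not start with https:// or http:// and a host"]
    faults = []
    if parts.username or parts.password:
        faults.append("contains credentials")
    if parts.hostname == "pivot.claude.ai":
        faults.append("leads to the add-in's own server")
    if parts.path.rstrip("/").endswith("/v1/traces"):
        faults.append("ends in /v1/traces")
    return faults
```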

Once the add-in has loaded a refused address, and until a corrected address
takes effect:

* The add-in sends no traces or logs, to your collector or to Anthropic, and
  does not send the headers you configured.
* The metrics and usage events that the add-in sends to Anthropic, which
  [What leaves the device](/docs/office-agents/data-storage#what-leaves-the-device)
  describes, are not affected. They report that an address was refused,
  without the address.
* The task pane shows no message. The browser console of the task pane shows
  one warning that starts with `[claude] Telemetry collector not used`.

When a corrected address takes effect depends on where you set it:

| Where the address is set | When the correction takes effect |
| - | - |
| Claude admin console | The next time the add-in loads |
| Enterprise Admin Console | As [Change settings or turn off sign-in](/docs/office-agents/admin-console#change-settings-or-turn-off-sign-in) describes |
| Bootstrap endpoint response | When the add-in next loads, or at its next scheduled call to the endpoint, before the response expires |
| Manifest URL or Entra ID claim | For users who are already connected, after they log out and sign in again. Logging out deletes their saved Outlook conversations and writing style |

## Set up the collector

Configuration differs by how your users sign in.

### Claude Enterprise organizations

An organization administrator sets the collector endpoint in the
Claude admin console under Organization settings, Data and privacy,
Monitoring, Office Agents. Three settings are available:

| Setting | Description |
| - | - |
| `otlp_endpoint` | Base URL of your OTLP collector. The add-in appends `/v1/traces` for spans and `/v1/logs` for log records |
| `otlp_protocol` | Required: `http/json` or `http/protobuf`. Unless Anthropic has turned on Protobuf export for your organization, the add-in sends OTLP/JSON with either choice |
| `otlp_headers` | Optional authentication headers in OpenTelemetry `key1=value1,key2=value2` format |

The add-in reads these settings when it loads and when a user signs in,
and waits up to 15 seconds for the answer. If a read fails, the add-in
tries up to three more times over the next two minutes. Only a collector
set in the Claude admin console is read this way.

Until an answer arrives, traces and diagnostic logs go to Anthropic's
collector, not to yours, through the allowlist filter that strips prompt
and tool content. If all four reads fail, they keep going there, and
none reach your collector, until a later read succeeds, which is usually
when the add-in next loads.

### Direct-provider deployments

Deployments that authenticate against Bedrock, Vertex AI, Foundry, or a
gateway supply these keys through the customer-configuration channels
described in
[Use Claude for M365 with third-party platforms](/docs/office-agents/third-party-platforms).

| Key | Format | Description |
| - | - | - |
| `otlp_endpoint` | HTTPS URL | Collector base URL. One trailing slash is stripped |
| `otlp_headers` | `key1=value1,key2=value2` | Optional authentication headers |
| `otlp_resource_attributes` | `key1=value1,key2=value2` | Optional attributes added to the resource of every span and log record. See [Label spans with resource attributes](#label-spans-with-resource-attributes) |

The `claude-for-msft-365-install` setup plugin writes these for you. To
set them by hand, use either channel below. A value in the bootstrap
response overrides the manifest parameter. If `entra_sso=1` is set and
the add-in signs in through your own Entra app registration, you can also
deliver these keys as ID token claims, as
[Per-user configuration](/docs/office-agents/third-party-platforms#per-user-configuration)
describes. Leave `otlp_headers` out of the claims when it holds a credential,
because
[other users can likely read extension attributes](/docs/office-agents/third-party-platforms#keep-credentials-out-of-extension-attributes).
Deliver it through a bootstrap endpoint instead.

**Manifest URL parameter.** Append the keys to the taskpane URL in your
custom manifest, with `otlp_headers` after `#` so the credential stays
out of
[server request logs](/docs/office-agents/third-party-platforms#keep-credentials-out-of-the-manifest-url-query-string).

```text theme={null}
https://pivot.claude.ai/?otlp_endpoint=https://otel-collector.example.com#otlp_headers=Authorization=Bearer%20<token>
```
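A minimal sketch that builds a URL of this shape, with the header value
percent-encoded and placed after `#`. It assumes a bearer token is the
only header. The function name is hypothetical.

```python
from urllib.parse import quote


def taskpane_url(endpoint: str, token: str) -> str:
    """Build a taskpane URL that keeps the credential in the fragment."""
    query = "otlp_endpoint=" + quote(endpoint, safe=":/")
    # Assumption: a single bearer token header. The space becomes %20.
    header_value = quote("Bearer " + token, safe="")
    # Browsers do not send the part after "#" to the server.
    return f"https://pivot.claude.ai/?{query}#otlp_headers=Authorization={header_value}"
```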

**Bootstrap endpoint response.** Include the keys in the JSON body your
bootstrap endpoint returns.

```json theme={null}
{
  "otlp_endpoint": "https://otel-collector.example.com",
  "otlp_headers": "Authorization=Bearer <token>"
}
```
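When both channels are set, the effective settings can be sketched as a
merge in which the bootstrap response wins, followed by the URL rules on
this page. The sketch assumes the override applies key by key and leaves
out ID token claims. The function name is hypothetical.

```python
def export_urls(manifest: dict, bootstrap: dict) -> dict:
    """Return the traces and logs URLs for the merged settings."""
    # Assumption: bootstrap values override manifest values key by key.
    settings = {**manifest, **bootstrap}
    # Only one trailing slash is stripped.
    base = settings["otlp_endpoint"].removesuffix("/")
    return {"traces": base + "/v1/traces", "logs": base + "/v1/logs"}
```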

### Label spans with resource attributes

The `otlp_resource_attributes` configuration key adds attributes of your
choice to the OpenTelemetry resource of every span and log record the
add-in sends to your collector. Use it when your collector or tracing
backend routes or filters on resource attributes, or to record which
team or user a span belongs to.

Set the key through a manifest, ID token claims, or a bootstrap
endpoint, the channels that
[Per-user configuration](/docs/office-agents/third-party-platforms#per-user-configuration)
describes. When users sign in with a Claude account, the add-in ignores
the key and takes its collector settings from the Claude admin console
or, for members who sign in through the
[Enterprise Admin Console](/docs/office-agents/admin-console), from that
console.

Write the value as one string of comma-separated `key=value` pairs. A
value cannot contain a comma, and the add-in ignores a pair with an empty
key or value. In a bootstrap response or an ID token claim, the add-in
uses each value as written and does not percent-decode it.

If one of your keys is one the add-in already sets, such as
`service.name`, your value replaces the add-in's.
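A minimal sketch of these parsing rules for a value from a bootstrap
response or claim. The function name is hypothetical.

```python
# Fixed values from the resource attributes table; git.sha varies by build.
DEFAULT_RESOURCE = {"service.name": "office-agent", "service.version": "1.0.0"}


def resource_attributes(value: str) -> dict:
    """Merge a key=value,key=value string over the add-in's defaults."""
    attrs = dict(DEFAULT_RESOURCE)
    for pair in value.split(","):
        # Each value is used as written, with no percent-decoding.
        key, _, item = pair.partition("=")
        if key and item:  # pairs with an empty key or value are ignored
            attrs[key] = item
    return attrs
```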

The add-in adds your attributes only to the spans and log records it
sends to your collector. It does not add them to the metrics it sends to
Anthropic.

Use the manifest for a value shared by everyone. In the manifest URL,
percent-encode any space, `&`, `#`, `+`, or `%` in a value.

The browser sends a value after `?` to `pivot.claude.ai` each time the
add-in loads, as
[Keep credentials out of the manifest URL query string](/docs/office-agents/third-party-platforms#keep-credentials-out-of-the-manifest-url-query-string)
explains. Put the key after `#` if a value names a person or team.

The following example adds the key to a manifest's existing taskpane URL
and labels every user's spans with an environment. It writes `&` as
`&amp;`, as the manifest XML requires.

```text theme={null}
https://pivot.claude.ai/?gateway=1&amp;m=excel3p-1.0.0.1&amp;otlp_endpoint=https://otel-collector.example.com&amp;otlp_resource_attributes=deployment.environment=prod
```
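The two escaping steps, percent-encoding first and XML escaping second,
can be sketched as follows. The sketch assumes the existing URL already
has a query string and no `#` part. The function and parameter names are
hypothetical.

```python
from urllib.parse import quote
from xml.sax.saxutils import escape


def manifest_url(existing_url: str, attrs: dict, names_people: bool = False) -> str:
    """Add otlp_resource_attributes to a URL and escape it for manifest XML."""
    # Percent-encode each value, which covers space, &, #, +, and %.
    value = ",".join(f"{key}={quote(item, safe='')}" for key, item in attrs.items())
    # Assumption: existing_url has a query string and no fragment yet.
    separator = "#" if names_people else "&"
    url = f"{existing_url}{separator}otlp_resource_attributes={value}"
    return escape(url)  # turns & into &amp;
```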

Use a bootstrap endpoint or a claim for a value that differs per user.
With `entra_sso=1`, the add-in sends the user's Microsoft Entra token
with each bootstrap request, so your endpoint can return a different
value for each user or team. With
[your own Entra app registration](/docs/office-agents/outlook#use-your-own-entra-app-instead),
an ID token claim can also carry a per-user value.

Unless members sign in through the Enterprise Admin Console, spans from
a direct-provider deployment carry no Claude user identity. A per-user
resource attribute is one way to tie them to a user.

The following bootstrap response labels one user's spans with that
user's ID and team. The value must be a JSON string, not an object or an
array.

```json theme={null}
{
  "otlp_endpoint": "https://otel-collector.example.com",
  "otlp_resource_attributes": "enduser.id=alice@example.com,team.name=platform"
}
```
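A minimal sketch of how a bootstrap endpoint might build that response.
It assumes your endpoint has already validated the user's Microsoft
Entra token and looked up the user's ID and team. The function name is
hypothetical.

```python
import json


def bootstrap_body(user_id: str, team: str) -> str:
    """Return a JSON body that labels one user's spans."""
    # Assumption: user_id and team come from a validated Entra token.
    attrs = {"enduser.id": user_id, "team.name": team}
    for key, value in attrs.items():
        # A comma would start a new pair, and an empty value is ignored.
        if not value or "," in value:
            raise ValueError(f"unusable value for {key}")
    return json.dumps({
        "otlp_endpoint": "https://otel-collector.example.com",
        # One string, not an object, and not percent-encoded.
        "otlp_resource_attributes": ",".join(f"{k}={v}" for k, v in attrs.items()),
    })
```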

### Attribute size cap

By default, the add-in truncates prompt, reply, tool-input, and
tool-output attributes at 4,000 characters each and marks them with a
trailing `…[truncated]`. To change the cap, set the
`otlp_attr_max_chars` configuration key to a positive integer. Values
are clamped to the range 256 to 32,000. Before raising the cap, confirm
your collector and tracing
backend accept attribute values of the configured size: many backends
truncate or drop over-limit attributes at ingest, and a dropped span is
lost from the audit trail entirely.
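A minimal sketch of the clamp. The function name is hypothetical.

```python
from typing import Optional


def effective_cap(configured: Optional[int] = None) -> int:
    """Return the cap after the default and the clamp are applied."""
    if configured is None:
        return 4000
    return max(256, min(configured, 32000))
```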

## Deployment modes

The audit trail differs slightly depending on the sign-in path. With
either sign-in, each file a user attaches produces a `file.upload` span
whenever your collector receives spans, and `agent.query` carries the
MCP connection counts.

The add-in records the MCP connection counts and the three `mcp.fetch_*`
attributes when it finishes loading the connectors of the user's Claude
account. The counts cover every MCP server that is connected or has
failed at that moment, including servers from your deployment's
configuration. On a third-party platform connection, including one that
your organization manages from the Enterprise Admin Console, the add-in
does not load a Claude account's connectors. The counts therefore read 0
even while MCP servers from your deployment's configuration are
connected.

**Claude Enterprise (OAuth):** prompts, tool inputs and outputs, and
document URLs, plus user identity (`user.email`, `user.account_uuid`,
`organization.id`).

**Direct provider (Bedrock, Vertex AI, Foundry, gateway):** core audit
trail with prompts, tool inputs and outputs, and document URLs. No
Claude user identity unless members sign in through the Enterprise Admin
Console.
[Reconstruct a user session](#reconstruct-a-user-session) describes how
to attribute activity to a user.

## Span reference

Each user turn produces up to six span types:

* `agent.query` is the root.
* `agent.stream` and `agent.compaction` are children of `agent.query`.
* `agent.tool_execution` is a child of `agent.stream`, or of
  `agent.query` when the tool starts after its model call has ended. A
  PowerPoint slide worker's tool call is a child of the
  `agent.tool_execution` span of its `delegate_slides` call.
* `agent.subagent_stream` is usually a child of the
  `agent.tool_execution` span of the tool that made the request, which
  for a PowerPoint slide worker is the `delegate_slides` span.
* `file.upload` arrives as a separate root span.
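A minimal sketch that rebuilds a turn's tree from its spans, using the
OTLP/JSON `spanId` and `parentSpanId` fields. Because delivery is best
effort, it treats a span whose parent never arrived as a root. The
function name is hypothetical.

```python
from collections import defaultdict


def render_tree(spans: list) -> list:
    """Return one indented line per span, children under their parent."""
    known = {span["spanId"] for span in spans}
    children = defaultdict(list)
    for span in spans:
        parent = span.get("parentSpanId")
        # A missing or unknown parent makes the span a root.
        children[parent if parent in known else None].append(span)

    lines = []

    def visit(parent, depth):
        for span in children[parent]:
            lines.append("  " * depth + span["name"])
            visit(span["spanId"], depth + 1)

    visit(None, 0)
    return lines
```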

`agent.query`, `agent.stream`, `agent.tool_execution`, and
`agent.compaction` each carry `agent.surface`, `agent.vendor`, and
`session.id`, so each can be filtered on its own. With a Claude account
or Claude for Government sign-in, they also carry `user.email`,
`user.bucket`, `user.account_uuid`, and `organization.id`.
`agent.subagent_stream` carries none of these. `file.upload` carries
`session.id` and, with one of those sign-ins, `user.email`. It has its
own trace ID, so correlate it to a turn by `session.id` and timestamp.
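One possible way to correlate an upload: pick the `agent.query` span in
the same session that starts closest in time. This nearest-start rule is
a heuristic of this sketch, not a rule of the add-in, and the flattened
span shape and function name are hypothetical.

```python
from typing import Optional


def turn_for_upload(upload: dict, queries: list) -> Optional[dict]:
    """Guess which agent.query span an upload belongs to."""
    # Assumption: each span is {"session.id": str, "start_ns": int}.
    same_session = [q for q in queries if q["session.id"] == upload["session.id"]]
    if not same_session:
        return None
    # Heuristic: the turn that starts nearest to the upload.
    return min(same_session, key=lambda q: abs(q["start_ns"] - upload["start_ns"]))
```

Compare the result with the turn's `file.upload.count` to catch wrong
matches.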

The attribute tables use three marks:

* *content*: the attribute carries user-generated data.
* *Claude sign-in only*: the attribute is sent only when users sign in
  with a Claude account or a Claude for Government sign-in. Members who
  sign in through the Enterprise Admin Console also get `user.email`,
  `user.bucket`, and `user.account_uuid`, and no other attribute with
  this mark. Claude for Government sign-ins never get
  `org.rate_limit_tier`.
* *managed settings document only*: the attribute is sent only to a
  collector delivered by an administrator-managed settings document, and
  only when the administrator selected the attribute's category, as
  described under [What the collector receives](#what-the-collector-receives).

### Resource attributes

These are set on every span and log record. A deployment configured
through a manifest, ID token claims, or a bootstrap endpoint can add its
own with the
[`otlp_resource_attributes` key](#label-spans-with-resource-attributes).

| Attribute | Description |
| - | - |
| `service.name` | Fixed value `office-agent` |
| `service.version` | Fixed value `1.0.0`. Use `git.sha` to identify the build |
| `git.sha` | Build commit |

### agent.query

Root span, one per user turn, sent when the turn ends. SpanKind `INTERNAL`.

| Attribute | Description |
| - | - |
| `agent.surface` | `sheet`, `doc`, `slide`, or `mail` |
| `agent.vendor` | `m`, for Microsoft |
| `user.message` *content* | User prompt, truncated per the attribute cap |
| `user.message_chars` | Pre-truncation length of the prompt |
| `session.id` | Random identifier the add-in generates when the task pane loads. A new one replaces it when the chat is cleared, for example when the user starts a new chat, deletes all chats, or signs out. Opening an earlier chat from the history list keeps it, so one value can cover several chats |
| `document.url` *content* | URL of the open Office document |
| `agent.selected_model` | Model selected for the session |
| `office.platform` | `PC`, `Mac`, `OfficeOnline`, `iOS`, `Android`, or `Universal` |
| `office.version` | Office build number |
| `user.email` *Claude sign-in only* | User email |
| `user.bucket` *Claude sign-in only* | A whole number from 0 to 29 that the add-in computes from a SHA-256 hash of the user's email, for approximate counts of users. The same email address always gives the same number. Different users can share a number, and the email cannot be worked out from it |
| `user.account_uuid` *Claude sign-in only* | Claude account UUID |
| `organization.id` *Claude sign-in only* | Claude organization UUID |
| `org.rate_limit_tier` *Claude sign-in only* | Subscription tier |
| `org.type` *Claude sign-in only* | The plan type of the user's Claude organization, such as `claude_team` or `claude_enterprise`. With a Claude for Government sign-in, the fixed value `external_gateway` |
| `mcp.configured_count` | MCP servers connected or failed when the add-in finished loading the connectors of the user's Claude account, including servers from your deployment's configuration. 0 on a third-party platform connection, including one managed from the Enterprise Admin Console |
| `mcp.connected_count` | Of the servers in `mcp.configured_count`, those that were connected |
| `mcp.failed_count` | Of the servers in `mcp.configured_count`, those that had failed to connect |
| `mcp.fetch_status` | How the add-in's reading of the list of the user's Claude account connectors ended, in the load that `mcp.configured_count` describes: `success`, `error`, `timeout`, `no_auth`, or `not_attempted` |
| `mcp.fetch_duration_ms` | Time the add-in spent reading that list, in milliseconds. The add-in reads the list in pages of up to 100 connectors, so the time can cover several requests. About 0 when `mcp.fetch_status` is `no_auth`, since no request is sent. Absent when `mcp.fetch_status` is `not_attempted` |
| `mcp.fetch_http_status` | HTTP status of the last response the add-in received while reading that list. With `error` or `timeout` it can be 200, from an earlier page of the list or from a response the add-in could not read. Absent when `mcp.fetch_status` is `not_attempted` or `no_auth`, and when no response arrived |
| `file.upload.count` | Files attached to the turn |
| `file.upload.image_count` | Of those files, images: MIME type `image/*` |
| `file.upload.document_count` | Of those files, documents: `application/pdf`, `application/json`, `application/xml`, any `text/*` type, and any MIME type that contains `document`, `spreadsheet`, or `presentation`, such as those of .docx, .xlsx, and .pptx files. Any other type, such as `application/msword` or `application/vnd.ms-excel`, counts under `file.upload.other_count` |
| `file.upload.other_count` | Of those files, all others |
| `file.upload.total_bytes` | Total uploaded bytes |
| `error.name` | Exception class name, on failure |
| `agent.query_phase` | Phase at failure, on failure |
| `sandbox.function_freeze` | `on` or `off`: whether an extra protection for the scripts Claude runs was active in this task pane. `off` needs no action. Not set until the task pane has run its first script |
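The rules behind the three `file.upload.*_count` attributes can be
sketched as a classifier on the MIME type. The function name is
hypothetical.

```python
DOCUMENT_TYPES = {"application/pdf", "application/json", "application/xml"}
DOCUMENT_WORDS = ("document", "spreadsheet", "presentation")


def upload_kind(mime_type: str) -> str:
    """Return "image", "document", or "other" for a MIME type."""
    if mime_type.startswith("image/"):
        return "image"
    if (
        mime_type in DOCUMENT_TYPES
        or mime_type.startswith("text/")
        or any(word in mime_type for word in DOCUMENT_WORDS)
    ):
        return "document"
    return "other"
```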

`mcp.fetch_status` takes one of five values:

* **success**: the add-in read the list.
* **error**: a request for the list was refused or failed.
* **timeout**: a response took more than 5 seconds.
* **no_auth**: the add-in had no Claude sign-in token to send.
* **not_attempted**: the load that `mcp.configured_count` describes had not
  finished by the end of the turn, or the add-in does not load the
  connectors of the user's Claude account, as on a third-party platform
  connection, including one managed from the Enterprise Admin Console.
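A minimal sketch of how a dashboard might read these values together with
`mcp.failed_count`. It treats `not_attempted` as unknown, since zero
counts do not mean that no servers were connected. The function name and
labels are hypothetical.

```python
def mcp_health(attrs: dict) -> str:
    """Summarize the MCP attributes of one agent.query span."""
    status = attrs.get("mcp.fetch_status")
    if status in (None, "not_attempted"):
        return "unknown"  # the counts say nothing reliable here
    if status in ("error", "timeout", "no_auth"):
        return "list not read"
    # The list was read, so the failed count is meaningful.
    return "servers failed" if attrs.get("mcp.failed_count", 0) > 0 else "ok"
```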

### agent.stream

One span per model API call of the main conversation, child of
`agent.query`. SpanKind `CLIENT`. Model requests that tools make on
their own get an `agent.subagent_stream` span instead, and the section
for that span below lists them. Some other requests, such as the check
of a memory before it is saved, have no span.

| Attribute | Description |
| - | - |
| `model` | Model ID used |
| `max_tokens` | Maximum output tokens requested |
| `agent.message_count` | Messages in the conversation at stream start |
| `input_tokens` | Input tokens billed |
| `output_tokens` | Output tokens billed |
| `cache_read_tokens` | Tokens served from prompt cache |
| `cache_creation_tokens` | Tokens written to prompt cache |
| `stop_reason` | `end_turn`, `tool_use`, `max_tokens`, and similar |
| `request_id` | The `id` field of the message the provider returned for this call. It is not the `request-id` response header. Absent when the call fails |
| `response` *content, managed settings document only* | Text of Claude's reply (its text blocks), truncated per the attribute cap |
| `response_chars` *managed settings document only* | Full reply length in characters, sent with `response` |
| `error.name` | On failure, the exception class name (`APIUserAbortError` when the user stops the call; `Aborted` when the add-in abandons the call to retry it, because the conversation was reset, or because the task pane closed or reloaded) |

The add-in requests prompt caching on every call. Cache token attributes
are set from the provider's response and omitted when the provider does
not return them.
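
Because the cache attributes can be absent, a report has to tolerate
missing keys. This sketch totals tokens per model, assuming each span is
a dictionary with `name` and `attributes` keys. That shape, the function
name, and the `calls_without_cache_data` key are hypothetical.

```python
from collections import Counter, defaultdict

TOKEN_ATTRS = (
    "input_tokens",
    "output_tokens",
    "cache_read_tokens",
    "cache_creation_tokens",
)


def token_totals_by_model(spans):
    """Hypothetical helper: sum agent.stream token counts per model."""
    totals = defaultdict(Counter)
    for span in spans:  # Assumed shape: {"name": ..., "attributes": {...}}
        if span["name"] != "agent.stream":
            continue
        attrs = span["attributes"]
        model_totals = totals[attrs.get("model", "unknown")]
        for key in TOKEN_ATTRS:
            model_totals[key] += attrs.get(key, 0)
        # Count calls with neither cache attribute, under a hypothetical key.
        if not any(key in attrs for key in TOKEN_ATTRS[2:]):
            model_totals["calls_without_cache_data"] += 1
    return dict(totals)
```

The separate count keeps "the provider reported no cache data" distinct
from "nothing was cached".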

### agent.tool_execution

At most one span per tool call. Its parent is the `agent.stream` span of
the model call that requested the tool, or `agent.query` when the tool
starts after that model call has ended. A PowerPoint slide worker's call
has another parent, described below. SpanKind `INTERNAL`. This is the
primary record of what the model did to the document.

In Claude for PowerPoint, with a Claude account sign-in, Claude can build
several slides at once with `delegate_slides`. Each tool call that the
add-in runs or refuses for a slide worker has a span of this type too.
That span's parent is the `delegate_slides` span. The worker's span carries no
`tool.accept_decision`: a worker's call never asks for approval, and the
one decision that covers the workers' edits is recorded on the
`delegate_slides` span. When the call succeeds, its `tool.output` holds
the text that the worker received, without pictures. Its duration
includes any wait behind the worker's earlier edits and checks of the
same slide, and it has no `tool_run` event.
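
To report an approval decision for a worker's call, read it from the
parent. A minimal sketch, assuming spans are dictionaries with `name`,
`trace_id`, `span_id`, `parent_span_id`, and `attributes` keys. The
shape and the function name are hypothetical.

```python
def accept_decision(span, spans):
    """Hypothetical helper: the decision that covers a tool span, or None."""
    own = span["attributes"].get("tool.accept_decision")
    if own is not None:
        return own
    # Assumed keys. Span IDs are matched within the same trace.
    parent_key = (span["trace_id"], span.get("parent_span_id"))
    for other in spans:
        if (other["trace_id"], other["span_id"]) != parent_key:
            continue
        # Only a delegate_slides parent holds the decision for its workers.
        if other["attributes"].get("tool_name") == "delegate_slides":
            return other["attributes"].get("tool.accept_decision")
    return None
```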

A call that the add-in refuses because it names another slide carries
`tool.error_type` `blocked`, and one that names a tool outside the
worker's set carries `unknown_tool`. A call that the add-in drops without
running has no span. The add-in drops a call when the reply that holds it:

* is cut off at its length limit
* arrives after the worker's last look at its slide, after Stop, or after
  the worker's time limit
* also holds a tool that the model provider runs

Some other tool calls have no span of this type either. They show only as the
`agent.subagent_stream` spans of the model requests that made them. A
slide worker that starts a web search, a web fetch, a tool search, or
code execution is stopped when the reply that holds that call arrives,
and the call has no span. A web search that the check behind Word's
`explain_edits` tool runs has no span either.

| Attribute | Description |
| - | - |
| `tool_name` | Tool identifier, for example `get_cell_ranges` or `execute_office_js`. MCP connector tools are recorded as `mcp_tool`. Any other name that is not one of the add-in's own tools is recorded as `unknown_tool` |
| `tool.id` | Unique invocation ID |
| `tool.caller` | `direct` for tools the add-in runs, or `server_tool` for tools the model provider runs |
| `tool.owner` | `first_party` for built-in tools, or `third_party` for MCP connector tools |
| `tool.read_write` | `read` or `write`. For `execute_office_js` and the other tools listed under `deferred` below, the value follows the permission mode and not what the tool does: `write` in "Ask before edits" and "Accept all edits" mode, `read` in "Skip all permissions" mode |
| `tool.accept_decision` | Whether the add-in required the user's approval before it started the tool: `manual`, `auto_accept`, or `deferred`. Not set when `tool.caller` is `server_tool`, or on a PowerPoint slide worker's call |
| `tool.input` *content* | Serialized tool input, truncated per the attribute cap. For `web_search` and `tool_search_tool_bm25`, the `query`. For `web_fetch`, the `url_host` and the full `url`, including any query string. The `url` omits any user name, password, and part after `#`, and the values of the seven query parameters that [What the collector receives](#what-the-collector-receives) names are replaced by `REDACTED`. For text that is not an `http` or `https` address, `url` is absent and `url_host` is `unknown`. Web fetch and tool search run only with a Claude account sign-in |
| `tool.success` | Boolean |
| `tool.output` *content* | Serialized tool output, truncated per the attribute cap. For `web_search`, the number of results and the API's error code, or `ok`. For `web_fetch`, that code, the host, and the length of the page's data in characters, which for a PDF is the length of its base64 text. For `tool_search_tool_bm25`, the number of results |
| `tool.output_chars` | Full output length in characters |
| `tool.error_type` | Error classification, on failure |
| `tool.office_error_code` | Error code from Microsoft's Office.js API, set mainly on failed `execute_office_js` calls, for example `PropertyNotLoaded` or `InvalidArgument`. The add-in records a code it does not recognize as `other`. Absent when the error has no such code, such as a JavaScript error in the script. `blob_not_found` is the add-in's own code, for a script that tried to attach an image but had none |
| `tool.office_error_location` | `chart` if Office.js reports that a failed call's error came from a chart object, otherwise `other`. Absent when Office.js reports no location |
| `sandbox.function_freeze` | `on` or `off`: whether an extra protection for the scripts Claude runs was active in this task pane. `off` needs no action. Not set until the task pane has run its first script |
| `tool.script_mentions_charts` | Boolean. Whether the script of an `execute_office_js` call contains `.charts`, the Office.js property that holds a worksheet's charts. Set when the span starts, so some calls that the user declines carry it too. Sheet surface only |

The add-in sets `tool.accept_decision` when the tool starts. The value
records whether the add-in required the user's approval at that moment.
It does not record whether an approval card was shown, before or during
the run, or what the user answered.

* **manual**: the add-in required the user's approval before the tool
  ran. If the user declined, or pressed Stop before answering, the span
  carries `tool.success` `false` and `tool.error_type` `user_rejected`.
* **auto_accept**: the add-in required no approval when the tool started.
  This is the value for most tools that only read, for most built-in
  edit tools while the permission mode is "Accept all edits" or "Skip
  all permissions", and for a connector tool after the user chose to
  always allow that connector's tools.
* **deferred**: the add-in required no approval when the tool started,
  and the tool is one of six that the add-in does not hold for approval
  before they start: `execute_office_js` (which runs a script Claude
  wrote), `store_blob`, and Outlook's `present_draft_email`,
  `present_draft_event`, `set_appointment_recurrence`, and
  `update_writing_style`.

Of the `deferred` tools, `execute_office_js` asks only if its script
reaches a step that needs approval, for example a change to the document
in "Ask before edits" mode or a mailbox search the user has not yet
allowed, so it can finish without showing an approval card.
`set_appointment_recurrence` and `update_writing_style` ask before they
write. The other three (`store_blob`, `present_draft_email`, and
`present_draft_event`) never ask. When the user declines an approval
card during the run, the call usually ends with `tool.success` `false`
and `tool.error_type` `user_rejected`.

The six tools are usually recorded as `deferred` in both "Ask before
edits" and "Accept all edits" mode, whether or not they change anything.
A script that only reads is `deferred` too. In "Skip all permissions"
mode they are usually recorded as `auto_accept`. Three can still ask
there: `execute_office_js` before a mailbox search the user has not yet
allowed or a step the add-in treats as a security risk, and
`set_appointment_recurrence` and `update_writing_style` before they
write.

To see every script Claude ran, including the ones that changed the
document, filter on `tool_name` `execute_office_js`. A filter or alert
on `auto_accept` alone misses every script in "Ask before edits" and
"Accept all edits" mode.
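
A sketch of that filter, assuming spans are dictionaries with `name`,
`start` (a sortable timestamp), and `attributes` keys. The shape and the
function name are hypothetical.

```python
def scripts_run(spans):
    """Hypothetical helper: every execute_office_js span, oldest first."""
    scripts = [
        span
        for span in spans  # Assumed keys: name, start, attributes.
        if span["name"] == "agent.tool_execution"
        # Match on the tool name, whatever tool.accept_decision holds.
        and span["attributes"].get("tool_name") == "execute_office_js"
    ]
    return sorted(scripts, key=lambda span: span["start"])
```

The result includes scripts that only read, because `tool.read_write`
follows the permission mode for this tool and cannot separate them.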

`auto_accept` tools can ask during the run too. Examples are
`update_instructions`, which changes the user's saved instructions, and
`update_setting`, which changes a setting such as web search. When the
user declines one of those changes, the span still carries
`tool.success` `true`, and `tool.output` holds the outcome.
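
A decline can therefore show up in two places. This sketch sorts a tool
span's attributes by where to look. The function name and the three
return labels are hypothetical, and the set holds only the two examples
named here, so treat it as incomplete.

```python
# Assumption: only the two documented examples. Others may exist.
ASKS_DURING_RUN = {"update_instructions", "update_setting"}


def decline_status(attrs):
    """Hypothetical helper: classify one agent.tool_execution span."""
    if attrs.get("tool.error_type") == "user_rejected":
        return "declined"
    if attrs.get("tool_name") in ASKS_DURING_RUN:
        # tool.success stays true on a decline, so read tool.output.
        return "check_output"
    return "no_decline_recorded"
```

The last label is deliberately weak: it says only that the span records
no decline, not that the user approved the call.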

### agent.subagent_stream

One span per model request that a tool makes by itself. These requests are:

* the visual check of a slide or a document
* each request of a PowerPoint slide worker
* the check behind Word's `explain_edits` tool

Its parent is the `agent.tool_execution` span of the tool call that
started it. For a slide worker's requests and visual checks, that is the
`delegate_slides` span, not the span of the worker's own call. When
several tools are running and the add-in cannot tell which one made the
request, the span is a root span with a trace ID of its own. SpanKind
`CLIENT`.

| Attribute | Description |
| - | - |
| `model` | Model ID used |
| `max_tokens` | Maximum output tokens requested |
| `input_tokens` | Input tokens billed |
| `output_tokens` | Output tokens billed |
| `cache_read_tokens` | Tokens served from prompt cache |
| `cache_creation_tokens` | Tokens written to prompt cache |
| `stop_reason` | As on `agent.stream` |
| `error.name` | Exception class name, on failure |

A request that completes carries `model`, `input_tokens`, and
`output_tokens`. Which of the other attributes it carries depends on the
tool.
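
A walk down one trace misses the root spans of this type. This sketch
totals tokens by the tool that started each request and keeps the rest
in a separate bucket. It assumes spans are dictionaries with `name`,
`trace_id`, `span_id`, `parent_span_id`, and `attributes` keys. The
shape, the function name, and the `unattributed` label are hypothetical.

```python
from collections import Counter


def subagent_tokens_by_tool(spans):
    """Hypothetical helper: input plus output tokens per starting tool."""
    # Assumed keys. Span IDs are indexed per trace.
    by_id = {(s["trace_id"], s["span_id"]): s for s in spans}
    totals = Counter()
    for span in spans:
        if span["name"] != "agent.subagent_stream":
            continue
        parent = by_id.get((span["trace_id"], span.get("parent_span_id")))
        # No parent found: a root span, or a parent that did not arrive.
        tool = "unattributed"
        if parent is not None:
            tool = parent["attributes"].get("tool_name", tool)
        attrs = span["attributes"]
        # A failed request may carry no token counts.
        totals[tool] += attrs.get("input_tokens", 0)
        totals[tool] += attrs.get("output_tokens", 0)
    return totals
```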

### agent.compaction

One span per automatic summarization of the conversation when the context
nears the window limit, child of `agent.query`. SpanKind `CLIENT`. Also
carries `office.platform` and `office.version`, in addition to the
identity attributes that the other `agent.*` spans carry.

| Attribute | Description |
| - | - |
| `compaction.pre_tokens` | Token count before summarization |
| `compaction.post_tokens` | Token count after summarization |
| `compaction.tokens_saved` | Difference between `compaction.pre_tokens` and `compaction.post_tokens` |
| `compaction.success` | Boolean |
| `compaction.trigger` | `reactive` when the request was too long, `proactive` when the summary ran before a request became too long |

### file.upload

One span per uploaded file, emitted as its own root span rather than
under `agent.query`. SpanKind `CLIENT`. Sent with either sign-in. Also
carries `session.id` and, with a Claude account or Claude for Government
sign-in, `user.email`. Correlate to the turn by `session.id` and
timestamp.

| Attribute | Description |
| - | - |
| `file.upload.size_bytes` | File size in bytes |
| `file.upload.mime_type` | MIME type |
| `file.upload.file_id` | Anthropic Files API identifier. When the file stays in the add-in instead, `local_` followed by a random UUID. Absent when the upload fails |
| `file.upload.success` | Boolean |
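
One way to correlate by `session.id` and timestamp is sketched here. It
assumes an upload belongs to the first turn of its session that ends at
or after the upload starts, which is a heuristic and not a documented
rule. The span keys `name`, `start`, `end`, and `attributes` and the
function name are hypothetical.

```python
def likely_turn(upload, spans):
    """Hypothetical helper: the agent.query span an upload may belong to."""
    session = upload["attributes"]["session.id"]
    candidates = [
        span
        for span in spans  # Assumed keys: name, start, end, attributes.
        if span["name"] == "agent.query"
        and span["attributes"].get("session.id") == session
        # Assumed heuristic: skip turns that ended before the upload began.
        and span["end"] >= upload["start"]
    ]
    return min(candidates, key=lambda span: span["start"], default=None)
```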

## Span events

Spans carry timestamped events for lifecycle transitions:

* `agent.query`: `exception`, `file_upload`
* `agent.stream`: `first_token`, `stream_complete`, `stream_error`
* `agent.tool_execution`: `tool_init`, `tool_run`, `tool_result`, `tool_error`
* `agent.subagent_stream`: `exception`, when a slide's visual check or a slide worker's request fails. A failed request of another kind shows only as `error.name` and an error status
* `agent.compaction`: `compaction_start`, `compaction_complete`, `compaction_error`
* `file.upload`: `exception`

Each `file_upload` event on `agent.query` describes one file attached to
the turn and carries three attributes:

| Attribute | Description |
| - | - |
| `file_id` | The same value as [`file.upload.file_id`](#file-upload) on that file's `file.upload` span |
| `mime_type` | The file's MIME type. It can differ from `file.upload.mime_type`, which records the type the browser reported before the upload |
| `content_category` | `image`, `document`, or `other`, by the same rules as `file.upload.image_count`, `file.upload.document_count`, and `file.upload.other_count` |

Every collector that receives spans gets these three attributes,
whichever [content categories](#what-the-collector-receives) it
receives.
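
Because `file_id` matches `file.upload.file_id`, the event can join a
turn to its upload spans by ID. A minimal sketch, assuming spans are
dictionaries with `name`, `attributes`, and `events` keys. The shape and
the function name are hypothetical.

```python
def uploads_for_turn(query, spans):
    """Hypothetical helper: map each attached file_id to its upload span."""
    uploads = {
        span["attributes"]["file.upload.file_id"]: span
        for span in spans  # Assumed keys: name, attributes, events.
        if span["name"] == "file.upload"
        # A failed upload has no file ID.
        and "file.upload.file_id" in span["attributes"]
    }
    file_ids = [
        event["attributes"]["file_id"]
        for event in query.get("events", [])
        if event["name"] == "file_upload"
    ]
    # None marks a file whose upload span was not received.
    return {file_id: uploads.get(file_id) for file_id in file_ids}
```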

One counter also appears as a span event. `office_agent.token.usage` is
emitted on each `agent.stream` span whose call completes, once for each
token type with a nonzero count, with `token_usage.type` (`input`,
`output`, `cacheRead`, or `cacheCreation`), `token_usage.model`, and
`token_usage.token_count`. A collector that receives only some content
categories gets this event without its attributes. The same counts are
on the `agent.stream` span as `input_tokens`, `output_tokens`,
`cache_read_tokens`, and `cache_creation_tokens`.
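
The event and the span attributes hold the same counts, so adding both
doubles the total. This sketch reads the events and falls back to the
span attributes when the events arrive without attributes. The span keys
`attributes` and `events` and the function name are hypothetical.

```python
# token_usage.type values mapped to the matching span attributes.
TYPE_TO_ATTR = {
    "input": "input_tokens",
    "output": "output_tokens",
    "cacheRead": "cache_read_tokens",
    "cacheCreation": "cache_creation_tokens",
}


def token_counts(span):
    """Hypothetical helper: nonzero counts for one agent.stream span."""
    counts = {}
    for event in span.get("events", []):  # Assumed keys: name, attributes.
        if event["name"] != "office_agent.token.usage":
            continue
        attrs = event.get("attributes", {})
        if "token_usage.type" in attrs:
            key = TYPE_TO_ATTR[attrs["token_usage.type"]]
            counts[key] = attrs["token_usage.token_count"]
    if counts:
        return counts
    # No usable event attributes: read the nonzero counts from the span.
    attrs = span["attributes"]
    return {key: attrs[key] for key in TYPE_TO_ATTR.values() if attrs.get(key)}
```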

The add-in's other counters, such as the Excel cell-edit collision count
and the Word document-edit counts, are not sent to custom collectors and do
not appear on spans.

## Reconstruct a user session

The span tree produces an ordered record of each turn's prompt and of
the tool calls that have `agent.tool_execution` spans, in both
deployment modes. When closing or reloading the pane cuts a turn off,
its `agent.query` span usually still arrives, with an error status. If
the span is lost in one of the ways that
[What the collector receives](#what-the-collector-receives) describes,
the prompt is missing and the turn's other spans name a parent that
never arrives. For the setups described under
[Set up the collector](#set-up-the-collector), the record does not include
the text of Claude's replies. It also leaves out the clarifying questions
that Claude asks the user with answer choices, and the user's answers.
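
Incomplete turns can be flagged by looking for parents that never
arrived. A minimal sketch, assuming spans are dictionaries with
`trace_id`, `span_id`, and `parent_span_id` keys. The shape and the
function name are hypothetical.

```python
def traces_missing_a_parent(spans):
    """Hypothetical helper: trace IDs where a named parent is absent."""
    # Assumed keys. Root spans have an empty or absent parent_span_id.
    received = {(s["trace_id"], s["span_id"]) for s in spans}
    return {
        s["trace_id"]
        for s in spans
        if s.get("parent_span_id")
        and (s["trace_id"], s["parent_span_id"]) not in received
    }
```

Run a check like this after a delay. The `agent.query` span is sent when
its turn ends, so a turn still in progress also appears to lack a parent.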

For Claude Enterprise deployments, filter `agent.query` spans by
`user.email` or `user.account_uuid` and `session.id`, order them by
timestamp, and read `user.message` and `document.url` for each turn.
Then follow each `agent.query` span's trace ID to its
`agent.tool_execution` descendants, ordered by timestamp, to see what
was attempted (`tool.input`), the result (`tool.output`), and whether
the add-in required the user's approval before the tool started
(`tool.accept_decision`).

For direct-provider deployments, filter `agent.query` spans by
`session.id` to isolate one session, and use `document.url` to identify
the file. Per-turn reconstruction then follows the same trace-ID walk.
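
The trace-ID walk for both deployment modes can be sketched as one
function. It assumes spans are dictionaries with `name`, `trace_id`,
`start` (a sortable timestamp), and `attributes` keys. That shape, the
function name, and the output keys are hypothetical.

```python
from collections import defaultdict


def reconstruct_session(spans, session_id, email=None):
    """Hypothetical helper: ordered turns, each with its tool calls."""
    # Assumed keys: name, trace_id, start, attributes.
    ordered = sorted(spans, key=lambda span: span["start"])
    tools = defaultdict(list)
    for span in ordered:
        if span["name"] == "agent.tool_execution":
            attrs = span["attributes"]
            tools[span["trace_id"]].append({
                "tool": attrs.get("tool_name"),
                "input": attrs.get("tool.input"),
                "output": attrs.get("tool.output"),
                "decision": attrs.get("tool.accept_decision"),
            })
    turns = []
    for span in ordered:
        attrs = span["attributes"]
        if span["name"] != "agent.query":
            continue
        if attrs.get("session.id") != session_id:
            continue
        # Pass email only when the spans carry user.email.
        if email is not None and attrs.get("user.email") != email:
            continue
        turns.append({
            "prompt": attrs.get("user.message"),
            "document": attrs.get("document.url"),
            "tools": tools[span["trace_id"]],
        })
    return turns
```

Grouping by trace ID rather than by parent picks up tool spans at any
depth, including the calls of PowerPoint slide workers.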

Where users sign in with neither a Claude account nor a Claude for
Government sign-in, the spans do not name the user. The add-in does not
send `session.id` to your model provider, gateway, bootstrap endpoint, or
identity provider, so their logs cannot be joined on it. The chat's model
requests carry a different identifier: the `session_id` key inside
`metadata.user_id` holds an ID the add-in keeps for each saved chat,
which does not match `session.id`.

To attribute a session to a user, take `request_id` from one of its
completed `agent.stream` spans and look for the same message `id` in the
logs of the service the add-in calls: your gateway, or your cloud
provider when the add-in connects to it directly. The response is
streamed, and the `id` arrives near the start of the stream, in the
`message_start` event. This works only if those logs record that `id`
and identify each user, which a gateway token shared by all users does
not do by itself.
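
A sketch of that join follows. It assumes the caller passes the spans of
one session as dictionaries with `name` and `attributes` keys, and that
each log row has `message_id` and `user` fields. Those shapes and the
function name are hypothetical, so adapt them to your own log format.

```python
def users_for_session(session_spans, log_rows):
    """Hypothetical helper: users whose logged message IDs match a span."""
    request_ids = {
        span["attributes"]["request_id"]
        for span in session_spans  # Assumed keys: name, attributes.
        if span["name"] == "agent.stream"
        # A failed call has no request_id.
        and "request_id" in span["attributes"]
    }
    # message_id and user are hypothetical log field names.
    return {
        row["user"]
        for row in log_rows
        if row.get("message_id") in request_ids and row.get("user")
    }
```

Returning a set keeps the gaps visible: an empty set means the logs
cannot attribute the session.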