# Claude for M365 overview
Source: https://claude.com/docs/office-agents/overview

Claude for Excel, PowerPoint, Word, and Outlook.

Claude for M365 is a set of Claude-powered add-ins that work inside your Microsoft
365 apps. Chat with Claude about the file or email you have open, ask it
to read or edit content, and move work between Excel, PowerPoint, Word,
and Outlook without leaving the app.

For Google Docs, Google Sheets, and Google Slides, see
[Use Claude in Google Docs, Sheets, and Slides](https://support.claude.com/en/articles/16951679).

## What's available today

The pages below cover each app's add-in and the features that span them.

* [Claude for Excel](/docs/office-agents/excel): read and write cells,
  formulas, formatting, pivot tables, and charts.
* [Claude for PowerPoint](/docs/office-agents/powerpoint): read, edit,
  and generate slides using your existing templates.
* [Claude for Word](/docs/office-agents/word): draft, redline, and
  review documents with tracked changes and comment-driven editing.
* [Claude for Outlook](/docs/office-agents/outlook): triage your inbox,
  draft replies in your voice, summarize threads, and find meeting times.
  Admins must complete a one-time
  [Microsoft Graph consent](/docs/office-agents/outlook#grant-microsoft-graph-consent)
  before deployment.
* [Work across M365 apps](/docs/office-agents/work-across-apps):
  Claude for Excel, PowerPoint, Word, and Outlook share conversation
  state, so actions in one app are informed by what happened in the
  others.
* [Connectors and Skills](/docs/office-agents/connectors-and-skills):
  extend Claude with external context and reusable task recipes.
* [Dictation](/docs/office-agents/dictation): speak prompts instead
  of typing them.

## Deployment

These pages cover enterprise admin setup, observability, and data handling.

* [Use Claude for M365 with third-party platforms](/docs/office-agents/third-party-platforms):
  connect through Amazon Bedrock, Google Cloud Vertex AI, Microsoft Foundry,
  or an LLM gateway.
* [Security, admin auditability, and analytics](/docs/office-agents/enterprise-readiness):
  security architecture diagrams, the OpenTelemetry audit trail, usage
  analytics, and spend tracking.
* [Configure a custom OpenTelemetry collector](/docs/office-agents/opentelemetry):
  route the audit trail to a collector you operate. Includes the
  configuration keys and span reference.
* [Data storage and retention](/docs/office-agents/data-storage):
  what the add-ins store on each device, what leaves the device, and how
  long that data is kept.
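
To give a sense of what consuming the audit trail from your own collector
might involve, here is a minimal sketch that flattens spans into one record
each. It assumes your collector hands you traces in the standard OTLP/JSON
encoding. The `audit_rows` helper, the span name `example.edit`, and the
attribute `example.app` are hypothetical placeholders; the real names are in
the span reference on the collector page.

```python
import json


def audit_rows(payload: str) -> list:
    """Hypothetical helper: flatten an OTLP/JSON trace export, one dict per span."""
    rows = []
    # OTLP nests spans as resourceSpans -> scopeSpans -> spans.
    for resource_spans in json.loads(payload).get("resourceSpans", []):
        for scope_spans in resource_spans.get("scopeSpans", []):
            for span in scope_spans.get("spans", []):
                # Keep string attributes only; other value types are skipped.
                attributes = {
                    attr["key"]: attr["value"]["stringValue"]
                    for attr in span.get("attributes", [])
                    if "stringValue" in attr.get("value", {})
                }
                rows.append({
                    "name": span["name"],
                    "trace_id": span["traceId"],
                    "attributes": attributes,
                })
    return rows


# Assumption: the span name, attribute key, and IDs below are made-up placeholders.
sample = json.dumps({"resourceSpans": [{"scopeSpans": [{"spans": [{
    "name": "example.edit",
    "traceId": "0123456789abcdef0123456789abcdef",
    "spanId": "0123456789abcdef",
    "attributes": [{"key": "example.app", "value": {"stringValue": "excel"}}],
}]}]}]})

for row in audit_rows(sample):
    print(row["name"], row["attributes"])
```

Keeping the trace ID on each record lets you group related spans again later.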