# Performance and limits
Source: https://claude.com/docs/office-agents/performance

How Claude for M365 works with a busy Office app, the size limits to know, and what to do when Office slows down or stops responding.

Claude for M365 does its work inside your Office app. When a file has very
large ranges, many shapes, or heavy formulas, the app can slow down or stop
responding.<sup>[\[1\]](#cite-note-1)</sup> This can happen with any heavy task in Office, with
or without Claude.

## Office runs one step at a time

Claude sends each step to Office and waits for Office to finish it. While
Office is busy, other actions can stall too.<sup>[\[1\]](#cite-note-1)</sup> A timeout or Stop ends
Claude's wait, but not the step Office already started.

![Claude sends a step and waits. Office runs the step, for example a recalculation, a large read, or a big slide edit. At the wait limit, Claude reports a timeout, but Office is still running the step. The wait limit is 90 seconds for steps where Claude runs code, 5 minutes for other steps, and 2 minutes on the web. Stop and a timeout end Claude's wait, not the step Office already started.](https://mintcdn.com/claude-ai/_Xjykq_jOPUQ7vjH/images/office-agents/performance/perf-one-step.png?fit=max\&auto=format\&n=_Xjykq_jOPUQ7vjH\&q=85\&s=86e807e77450672873ddcbd4e16578d3)
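
This minimal sketch shows why a timeout does not stop the step. It assumes a
single worker thread can stand in for Office. The names `send_step` and
`heavy_step` and the short durations are hypothetical, and this is not how
Claude for M365 is built.

```python
import time
from concurrent.futures import ThreadPoolExecutor
from concurrent.futures import TimeoutError as WaitTimeout


def send_step(office, step, wait_limit):
    """Hypothetical helper: send one step, wait at most wait_limit seconds."""
    future = office.submit(step)
    try:
        return future, future.result(timeout=wait_limit)
    except WaitTimeout:
        # Only the wait ends here. The worker keeps running the step.
        return future, "timeout"


def heavy_step():
    """Hypothetical stand-in for a long recalculation."""
    time.sleep(0.5)
    return "done"


# Assumption: one worker models an app that runs one step at a time.
with ThreadPoolExecutor(max_workers=1) as office:
    future, outcome = send_step(office, heavy_step, wait_limit=0.05)
    still_running = not future.done()
    print(outcome, still_running)  # timeout True
    final = future.result()  # wait for the step to finish
    print(final)  # done
```

In this model, anything you submit right after the timeout waits behind the
unfinished step.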

Four habits reduce slowdowns.

* **Let each step finish**: do not click, type, edit, run macros, or start a
  data refresh while Claude works. If a refresh is already running, wait for
  it or stop it with Esc or Stop Refresh.<sup>[\[2\]](#cite-note-2)</sup> If Office asks whether to
  keep running the add-in, continue.<sup>[\[3\]](#cite-note-3)</sup>
* **Give Claude only what the task needs**: name the sheet and range, or
  copy the sheets you need into a new workbook.
* **Ask for large changes one step at a time**: split a big job into
  smaller requests.
* **Wait after a timeout**: let Office respond, save, then ask for a
  smaller step.
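
Naming the range and splitting the job can be sketched together. The sheet
name, the columns, the request wording, and the batch size of 5,000 rows are
hypothetical. Pick a size that finishes well within the wait limit for your
file.

```python
def row_batches(first_row, last_row, rows_per_request):
    """Yield inclusive (start, end) row pairs that cover the whole span."""
    for start in range(first_row, last_row + 1, rows_per_request):
        yield start, min(start + rows_per_request - 1, last_row)


# Hypothetical sheet, columns, and batch size.
requests = [
    f"On sheet Sales, clean up the dates in A{start}:D{end}"
    for start, end in row_batches(2, 12_000, 5_000)
]
for request in requests:
    print(request)
# On sheet Sales, clean up the dates in A2:D5001
# On sheet Sales, clean up the dates in A5002:D10001
# On sheet Sales, clean up the dates in A10002:D12000
```

Send one request, let it finish, then send the next.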

## Limits to know

These limits come from Claude for M365 and from Office itself.

| Limit | Value | What it means for you |
| - | - | - |
| Wait for a step where Claude runs code | 90 seconds | A heavy step can time out |
| Wait for other steps, such as writing cells | 5 minutes on the desktop, 2 minutes on the web | A heavy step can time out |
| Wait for a Word text edit | 30 seconds | A heavy edit can time out |
| Cells returned by one Claude read in Excel | 2,000 cells with data | Claude reads a large sheet in several steps |
| Cells Office reads from one range | 5,000,000<sup>[\[3\]](#cite-note-3)</sup> | A larger read can fail |
| One request in Excel on the web | 5 MB<sup>[\[3\]](#cite-note-3)</sup> | Large reads and writes can fail on the web |
| Command batches waiting in Office | 50<sup>[\[4\]](#cite-note-4)</sup> | More batches cause errors |
| Workbook opened in a browser | Up to 100 MB, depending on your subscription<sup>[\[5\]](#cite-note-5)</sup> | Open larger files in Excel on the desktop |
| Memory for 32-bit Excel | Up to 4 GB on 64-bit Windows<sup>[\[6\]](#cite-note-6)</sup> | Use 64-bit Office for large workbooks |
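
The two Excel read limits in the table measure different things: cells with
data per Claude read, and cells in one Office range. This sketch applies both.
The `plan_read` helper and the sheet size are hypothetical, and the read count
is a lower bound that assumes every read comes back full.

```python
import math

CLAUDE_CELLS_PER_READ = 2_000  # cells with data, from the table
OFFICE_CELLS_PER_RANGE = 5_000_000  # cells in one range, from the table


def plan_read(cells_with_data, cells_in_range):
    """Hypothetical helper: return (minimum reads, fits one Office read)."""
    # Assumption: every read returns the full 2,000 cells.
    min_reads = math.ceil(cells_with_data / CLAUDE_CELLS_PER_READ)
    return min_reads, cells_in_range <= OFFICE_CELLS_PER_RANGE


# Hypothetical sheet: 50,000 rows by 12 columns, every cell filled.
cells = 50_000 * 12
print(plan_read(cells, cells))  # (300, True)
```

A sheet can be far below the Office limit and still need hundreds of reads, so
a named range saves many steps.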

## File size and risk

Sessions with larger files more often end with a step that never finished.
An unfinished step is how Claude for M365 detects an Office crash, a force
quit, or a reload. Larger files also mean longer sessions, which leaves more
time for such an event. The chart is based on Claude for M365 usage and shows
direction, not measured values.

![Directional chart of risk by file size. In Excel, measured by total used cells across all sheets, risk is lowest under 1 million cells, higher from 1 to 5 million, and highest over 5 million. In PowerPoint, measured by slides, risk is lowest under 100 slides, higher from 100 to 199, and highest at 200 or more. The chart shows direction, not measured values.](https://mintcdn.com/claude-ai/_Xjykq_jOPUQ7vjH/images/office-agents/performance/perf-risk.png?fit=max\&auto=format\&n=_Xjykq_jOPUQ7vjH\&q=85\&s=c018954e584a7b8fe3712b69b226f106)

The risk rises steadily, without a sharp threshold. Treat the bands as guides.

| File | Works well | Higher risk, so narrow your requests | Use at your own risk |
| - | - | - | - |
| Excel, total used cells across all sheets | Under 1 million | 1 to 5 million | Over 5 million |
| PowerPoint, slides | Under 100 | 100 to 199 | 200 or more |
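
If you screen many files, the bands can be written as two small checks. The
function names and labels are hypothetical, and the result is a guide, not a
threshold.

```python
def excel_band(total_used_cells):
    """Band for total used cells across all sheets."""
    if total_used_cells < 1_000_000:
        return "works well"
    if total_used_cells <= 5_000_000:  # 1 to 5 million, inclusive
        return "higher risk"
    return "own risk"


def powerpoint_band(slides):
    """Band for the number of slides."""
    if slides < 100:
        return "works well"
    if slides < 200:  # 100 to 199
        return "higher risk"
    return "own risk"


print(excel_band(2_600_000))  # higher risk
print(powerpoint_band(200))  # own risk
```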

To estimate the total for a workbook, go to each sheet and press Ctrl+End to
move to its last cell.<sup>[\[7\]](#cite-note-7)</sup> Multiply the number of the last row by the
number of the last column, then add the results for all sheets. A last cell
of Z100000 is column 26 and row 100,000, so the sheet counts as 26 × 100,000 =
2.6 million cells. Formatting on empty cells moves the last cell, so a sheet
can count as larger than its data.<sup>[\[7\]](#cite-note-7)</sup>

A single sheet with more than 5 million cells also exceeds the limit for one
Office read.<sup>[\[3\]](#cite-note-3)</sup>
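
The estimate can be sketched from the addresses that Ctrl+End gives you. The
`used_cells` helper, the sheet names, and the addresses other than Z100000 are
hypothetical. The sketch assumes A1-style addresses without `$` signs.

```python
import re

ONE_READ_LIMIT = 5_000_000  # cells Office reads from one range


def used_cells(last_cell):
    """Return last column number times last row number for an A1 address."""
    match = re.fullmatch(r"([A-Z]+)([0-9]+)", last_cell.upper())
    if match is None:
        raise ValueError(f"not an A1 address: {last_cell}")
    letters, row = match.groups()
    column = 0
    for letter in letters:
        # Column letters count in base 26 with A = 1, so Z = 26 and AA = 27.
        column = column * 26 + ord(letter) - ord("A") + 1
    return column * int(row)


# Hypothetical workbook: sheet name -> last cell.
last_cells = {"Data": "Z100000", "Archive": "AB200000", "Summary": "H50"}
sizes = {sheet: used_cells(cell) for sheet, cell in last_cells.items()}
total = sum(sizes.values())
too_large = [sheet for sheet, size in sizes.items() if size > ONE_READ_LIMIT]
print(total)  # 8200400
print(too_large)  # ['Archive']
```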

## Limit what is open at once

Workbooks that you open in the same instance of Excel share one Excel
process, and each workbook has its own Claude pane.<sup>[\[8\]](#cite-note-8)</sup> Every pane
sends its commands to that process. Office queues the command batches it
receives, up to 50 at a time.<sup>[\[4\]](#cite-note-4)</sup> When the computer is short of CPU
or memory, the wait grows, and Excel can stall or crash.

![One Excel process contains three workbooks, each with its own Claude pane. The commands from all three panes go into a single command queue in the same process. The process runs on a computer with limited CPU and memory. When CPU and memory run short, waits grow and Excel can stall or crash. Keep only the files you need open.](https://mintcdn.com/claude-ai/_Xjykq_jOPUQ7vjH/images/office-agents/performance/perf-shared-process.png?fit=max\&auto=format\&n=_Xjykq_jOPUQ7vjH\&q=85\&s=524e1317ae5b08f66fe51b4dcf8373ae)
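
A bounded queue is a rough model of this sharing. The sketch assumes the worst
case, where Excel is busy and removes nothing from the queue. The `simulate`
helper and the count of 20 batches per pane are hypothetical.

```python
import queue

QUEUE_LIMIT = 50  # command batches waiting in Office


def simulate(panes, batches_per_pane):
    """Return (queued, rejected) when all panes feed one shared queue."""
    commands = queue.Queue(maxsize=QUEUE_LIMIT)
    rejected = 0
    for batch in range(batches_per_pane):
        for pane in range(panes):
            try:
                commands.put_nowait((pane, batch))
            except queue.Full:
                rejected += 1  # stands in for the error Office raises
    # Assumption: Excel is busy, so nothing leaves the queue.
    return commands.qsize(), rejected


print(simulate(panes=1, batches_per_pane=20))  # (20, 0)
print(simulate(panes=3, batches_per_pane=20))  # (50, 10)
```

In this model, a load that is safe for one pane overflows the queue when three
panes send it at once.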

Other Office apps run in their own processes, but they share the same CPU and
memory. Office starts to monitor add-in memory when the device passes 80%
memory use.<sup>[\[3\]](#cite-note-3)</sup>

* Close the files you are not working in.
* For large files, work in one file at a time.
* When Claude works across Office apps, ask it to finish in one app before it
  moves to the next. See [Work across M365 apps](/docs/office-agents/work-across-apps).
* If Excel runs out of memory with several workbooks open, open Excel in a new
  instance.<sup>[\[8\]](#cite-note-8)</sup>

## Lighter files respond faster

A smaller used range and lighter formulas shorten the time Office needs for
each step.

### Make large workbooks lighter

Excel has built-in tools that show what makes a workbook heavy.

| Task | Where in Excel |
| - | - |
| See counts of cells, formulas, and objects | Review, Workbook Statistics<sup>[\[9\]](#cite-note-9)</sup> |
| Remove formatting from empty cells | Review, Check Performance<sup>[\[10\]](#cite-note-10)</sup> |
| Find hidden shapes and pictures | Home, Find & Select, Selection Pane<sup>[\[11\]](#cite-note-11)</sup> |

Save a copy of the workbook before you run Check Performance. It removes
formatting from cells that look empty, including cells used for pixel
art.<sup>[\[10\]](#cite-note-10)</sup>

If the workbook is still too large, copy the sheets you need into a new
workbook.<sup>[\[11\]](#cite-note-11)</sup>

### Ask for formulas that calculate fast

Some formulas make Excel recalculate far more cells than others. Ask Claude
for these forms.

* **Conditional sums and counts**: SUMIFS, COUNTIFS, and AVERAGEIFS. They
  calculate much faster than array formulas.<sup>[\[12\]](#cite-note-12)</sup>
* **Today's date**: TODAY in a single cell that other cells refer to, in
  place of TODAY in every formula.<sup>[\[11\]](#cite-note-11)</sup>
* **Direct references**: cell references in place of OFFSET and INDIRECT.
  These functions are volatile, so Excel recalculates them at every
  recalculation, even when their inputs did not change.<sup>[\[13\]](#cite-note-13)</sup>
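
To find candidates for these rewrites, you can scan formula text for the
function names in the list. This is a minimal sketch with hypothetical cells
and formulas. It covers only these three names and can also match text inside
a quoted string.

```python
import re

# Only the functions named in this section, not every volatile function.
PATTERN = re.compile(r"\b(OFFSET|INDIRECT|TODAY)\s*\(", re.IGNORECASE)


def volatile_calls(formulas):
    """Map each cell to the listed functions its formula text calls."""
    found = {}
    for cell, formula in formulas.items():
        names = sorted({name.upper() for name in PATTERN.findall(formula)})
        if names:
            found[cell] = names
    return found


# Hypothetical formulas. H1 is assumed to hold the single =TODAY().
formulas = {
    "D2": '=SUMIFS(C2:C1000,A2:A1000,"East")',
    "D3": "=SUM(OFFSET(C2,0,0,10,1))",
    "D4": "=TODAY()-B4",
    "D5": "=$H$1-B5",
}
print(volatile_calls(formulas))  # {'D3': ['OFFSET'], 'D4': ['TODAY']}
```

Here `D3` could become `=SUM(C2:C11)`, and `D4` could refer to `$H$1` the way
`D5` does.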

### Pause calculation during large changes

In Automatic mode, Excel recalculates dependent formulas after every change.
For large formula changes, pause recalculation until Claude is done.

**1. Set calculation to manual**

On the Formulas tab, select Calculation Options, Manual.<sup>[\[14\]](#cite-note-14)</sup>
The Automatic except for Data Tables option is not enough. It skips only data
tables, and ordinary formulas still recalculate after every change.

**2. Ask Claude for the changes**

Claude writes the formulas without a recalculation after each one.

**3. Recalculate**

Press F9 when Claude is done. In Manual mode, formula results stay out of
date until you press F9.

**4. Check the results**

Ask Claude to verify the formulas after the recalculation.

**5. Turn automatic calculation back on**

Select Calculation Options, Automatic.

> [!NOTE]
>
> Manual calculation applies to every open workbook in Excel on the desktop.<sup>[\[15\]](#cite-note-15)</sup>
> In Excel on the web it applies only to the current workbook. In Manual mode,
> saving can recalculate the workbook.<sup>[\[14\]](#cite-note-14)</sup>
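
A toy model shows what the steps save and why step 3 matters. `ToyWorkbook`
is hypothetical. It assumes one recalculation per change in Automatic mode and
ignores how many cells each recalculation touches.

```python
class ToyWorkbook:
    """Hypothetical model that only counts recalculations."""

    def __init__(self, automatic):
        self.automatic = automatic
        self.recalculations = 0
        self.out_of_date = False

    def write_formula(self):
        self.out_of_date = True
        if self.automatic:  # assumption: one recalculation per change
            self.recalculate()

    def recalculate(self):
        """Stands in for pressing F9."""
        self.recalculations += 1
        self.out_of_date = False


auto, manual = ToyWorkbook(automatic=True), ToyWorkbook(automatic=False)
for _ in range(500):
    auto.write_formula()
    manual.write_formula()

stale_before_f9 = manual.out_of_date
manual.recalculate()
print(auto.recalculations, manual.recalculations)  # 500 1
print(stale_before_f9, manual.out_of_date)  # True False
```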

### Make large presentations lighter

Large pictures and media make a presentation larger.<sup>[\[16\]](#cite-note-16)</sup> Compress them
before you ask Claude for large changes.

| Task | Where in PowerPoint |
| - | - |
| Compress pictures | Picture Format, Compress Pictures, with "Apply only to this picture" cleared<sup>[\[16\]](#cite-note-16)</sup> |
| Compress audio and video | File, Info, Compress Media, in PowerPoint on Windows<sup>[\[17\]](#cite-note-17)</sup> |

Save a copy of the presentation before you compress. Deleting cropped picture
areas and discarding editing data cannot be undone.<sup>[\[16\]](#cite-note-16)</sup>
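
To see which pictures and media are worth compressing, you can list them by
size. A `.pptx` file is a ZIP package, and this sketch assumes embedded media
sits under `ppt/media/`. The `largest_media` helper and the sample part names
are hypothetical. The code only reads the file.

```python
import io
import zipfile


def largest_media(pptx, top=5):
    """Return (part name, bytes stored in the file), largest first."""
    with zipfile.ZipFile(pptx) as package:
        media = [
            (info.filename, info.compress_size)
            for info in package.infolist()
            # Assumption: embedded pictures, audio, and video live here.
            if info.filename.startswith("ppt/media/")
        ]
    return sorted(media, key=lambda item: item[1], reverse=True)[:top]


# Hypothetical in-memory package, stored without compression.
sample = io.BytesIO()
with zipfile.ZipFile(sample, "w") as package:
    package.writestr("ppt/slides/slide1.xml", "<sld/>")
    package.writestr("ppt/media/image1.png", bytes(3_000))
    package.writestr("ppt/media/media1.mp4", bytes(9_000))

for name, size in largest_media(sample):
    print(name, size)
# ppt/media/media1.mp4 9000
# ppt/media/image1.png 3000
```

For a real deck, pass the path of your saved copy to `largest_media`.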

Ask Claude to change a few slides at a time.

## When Office stops responding

Use this table when Office stops responding during a request.

| Situation | What to do |
| - | - |
| Claude waits on a step | Wait. Do not click repeatedly. |
| Claude reports a timeout | Wait until Office responds, save, then ask for a smaller step. The step can still be running in Office. |
| Office closes | Reopen the file and look for the Document Recovery pane.<sup>[\[18\]](#cite-note-18)</sup> Start a new chat with a smaller request. |
| It happens often | Send your IT admin the transcript and the time of the problem. |

When something goes wrong, recover your work, then save the chat for your admin.

**1. Recover your work**

Reopen the app and look for the Document Recovery pane.<sup>[\[18\]](#cite-note-18)</sup>
In Excel, you can also go to File, Info, Manage Document, Recover Unsaved
Workbooks.<sup>[\[19\]](#cite-note-19)</sup>

**2. Download the chat**

In the Claude pane, select More options, then Download Transcript.

**3. Send it to IT**

Send the transcript file and the time of the problem through your usual
support channel. The file contains your chat.

## Investigate a crash or hang

Windows, Office, and Claude each keep a record of what happened. Start with
the time of the problem, then check the records below in order. The Windows
and Office records exist on Windows only.

![Four sources of records, in order. First, the user: the time of the problem, which is the key to every record, and the transcript of what Claude was doing. Second, Windows only: Reliability Monitor with a daily crash and hang timeline, Event Viewer with event 1000 for a crash and 1002 for a hang, and Windows Error Reporting files for crashes and hangs. Third, Office: the Telemetry Log with add-in CPU and error events, which stays off until an admin enables it. Fourth, your collector: an OpenTelemetry trace for every user turn.](https://mintcdn.com/claude-ai/_Xjykq_jOPUQ7vjH/images/office-agents/performance/perf-where-to-look.png?fit=max\&auto=format\&n=_Xjykq_jOPUQ7vjH\&q=85\&s=d62ef0be87cdd199fb375df256ef2642)

### Collect the user's report

The time of the problem is the key to every other record. Ask the user for
the time, the Office app, and whether Office closed or stopped responding.

Next, ask the user to select More options in the Claude pane, then Download
Transcript. The transcript shows what Claude was doing when the problem
started.

### Check Reliability Monitor

Reliability Monitor shows a daily timeline of app crashes and hangs. Use it
to confirm that the problem happened and to see how often it repeats.
Press Windows+R and run this command.<sup>[\[20\]](#cite-note-20)</sup>

```text
perfmon /rel
```

### Read Event Viewer

Event Viewer separates a crash from a hang. Open Event Viewer, select
Windows Logs, then Application. Look for events from `EXCEL.EXE`,
`POWERPNT.EXE`, `WINWORD.EXE`, or `OUTLOOK.EXE` near the time of the
problem.

* **Event 1000**: a crash. The event names the faulting module.<sup>[\[21\]](#cite-note-21)</sup>
* **Event 1002**: a hang.<sup>[\[22\]](#cite-note-22)</sup>
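
The same search can be scripted with the Windows `wevtutil` command in place
of the Event Viewer window. This sketch builds a query for both event IDs
around the reported time. The `build_query` helper, the 15-minute window, and
the sample time are hypothetical.

```python
import subprocess
import sys
from datetime import datetime, timedelta, timezone


def build_query(when, minutes=15):
    """Build a wevtutil command for events 1000 and 1002 near `when`."""
    utc = when.astimezone(timezone.utc)  # the query compares UTC times
    window = timedelta(minutes=minutes)
    start = (utc - window).strftime("%Y-%m-%dT%H:%M:%S.000Z")
    end = (utc + window).strftime("%Y-%m-%dT%H:%M:%S.000Z")
    xpath = (
        "*[System[(EventID=1000 or EventID=1002) and "
        f"TimeCreated[@SystemTime>='{start}' and @SystemTime<='{end}']]]"
    )
    # qe: query events, /f:text: plain text, /rd:true: newest first.
    return ["wevtutil", "qe", "Application", f"/q:{xpath}", "/f:text", "/rd:true"]


# Hypothetical time reported by the user.
command = build_query(datetime(2025, 1, 15, 14, 30, tzinfo=timezone.utc))
if sys.platform == "win32":
    subprocess.run(command, check=False)
else:
    print(command)
```

The query does not filter by app, so look for the Office process names in the
output.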

### Find Windows Error Reporting files

Windows Error Reporting keeps a report for each crash or hang. The reports
are in one of two folders.<sup>[\[23\]](#cite-note-23)</sup>

The folder for the signed-in user:

```text
%LOCALAPPDATA%\Microsoft\Windows\WER\ReportArchive
```

The folder for the whole machine:

```text
C:\ProgramData\Microsoft\Windows\WER\ReportArchive
```
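
This sketch searches both folders for Office reports near the time of the
problem. It assumes that each report name contains the process name and that
the modified time is close to the crash or hang. The `reports_near` helper,
the window, and the sample time are hypothetical.

```python
import os
from datetime import datetime, timedelta
from pathlib import Path

FOLDERS = [
    os.path.expandvars(r"%LOCALAPPDATA%\Microsoft\Windows\WER\ReportArchive"),
    r"C:\ProgramData\Microsoft\Windows\WER\ReportArchive",
]
OFFICE_APPS = ("EXCEL.EXE", "POWERPNT.EXE", "WINWORD.EXE", "OUTLOOK.EXE")


def reports_near(folders, when, minutes=15):
    """Return Office reports modified near `when`, a local time."""
    window = timedelta(minutes=minutes)
    hits = []
    for folder in map(Path, folders):
        try:
            entries = list(folder.iterdir())
        except (FileNotFoundError, PermissionError):
            continue  # skip folders that are missing or not readable
        for entry in entries:
            # Assumption: the report name contains the process name.
            if not any(app in entry.name.upper() for app in OFFICE_APPS):
                continue
            modified = datetime.fromtimestamp(entry.stat().st_mtime)
            if abs(modified - when) <= window:
                hits.append(entry)
    return sorted(hits)


# Hypothetical time reported by the user.
for report in reports_near(FOLDERS, datetime(2025, 1, 15, 14, 30)):
    print(report)
```

The sketch skips folders it cannot read, so an empty result can mean that you
need to run it as an administrator.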

### Check the Office Telemetry Log

The Office Telemetry Log can list add-in CPU and runtime error
events.<sup>[\[24\]](#cite-note-24)</sup> It records events only after you turn on the
`EnableLogging` policy.<sup>[\[25\]](#cite-note-25)</sup> Microsoft no longer supports the
Office Telemetry Dashboard but keeps the log.<sup>[\[26\]](#cite-note-26)</sup>

After you turn on the policy, open this folder:

```text
%LOCALAPPDATA%\Microsoft\Office\16.0\Telemetry
```
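
If the folder is empty, check whether the policy reached the device. This
read-only sketch assumes the policy is a DWORD named `EnableLogging` under the
registry key in the code, with 1 meaning on. Confirm the key against the
Microsoft deployment page. The helper names are hypothetical.

```python
import sys

# Assumption: registry location of the policy. Verify before you rely on it.
POLICY_KEY = r"Software\Policies\Microsoft\Office\16.0\OSM"


def read_policy():
    """Return the EnableLogging value, or None if it cannot be found."""
    if sys.platform != "win32":
        return None
    import winreg  # available on Windows only

    try:
        with winreg.OpenKey(winreg.HKEY_CURRENT_USER, POLICY_KEY) as key:
            value, _value_type = winreg.QueryValueEx(key, "EnableLogging")
            return value
    except FileNotFoundError:
        return None  # the key or the value does not exist


def describe(value):
    """Turn the raw value into a short status. Assumption: 1 means on."""
    if value is None:
        return "not set, so logging is off by default"
    return "on" if value == 1 else "off"


print(describe(read_policy()))
```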

### Search your OpenTelemetry collector

Your collector can hold traces of what Claude did in each turn,
including steps that failed. Search it for traces at the time of the
problem. See
[Configure a custom OpenTelemetry collector](/docs/office-agents/opentelemetry).
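
How you search depends on your backend. This sketch assumes your collector
writes traces to a file as OTLP JSON, one request per line. The `spans_near`
helper, the window, and the sample span names and trace IDs are hypothetical,
not the names Claude for M365 sends.

```python
import json
from datetime import datetime, timezone

NANOS = 1_000_000_000
STATUS_ERROR = 2  # OTLP status code for a failed span


def spans_near(lines, when, minutes=15):
    """Yield (trace ID, span name, failed) for spans that start near `when`."""
    center = int(when.timestamp()) * NANOS
    window = minutes * 60 * NANOS
    for line in lines:
        # Assumption: each line is one OTLP JSON trace export request.
        for resource in json.loads(line).get("resourceSpans", []):
            for scope in resource.get("scopeSpans", []):
                for span in scope.get("spans", []):
                    if abs(int(span["startTimeUnixNano"]) - center) <= window:
                        code = span.get("status", {}).get("code")
                        yield span["traceId"], span["name"], code == STATUS_ERROR


# Hypothetical data: one failed span a minute later, one span two hours later.
when = datetime(2025, 1, 15, 14, 30, tzinfo=timezone.utc)
base = int(when.timestamp()) * NANOS
spans = [
    {"traceId": "t1", "name": "step-a", "status": {"code": 2},
     "startTimeUnixNano": str(base + 60 * NANOS)},
    {"traceId": "t2", "name": "step-b",
     "startTimeUnixNano": str(base + 7_200 * NANOS)},
]
line = json.dumps({"resourceSpans": [{"scopeSpans": [{"spans": spans}]}]})
print(list(spans_near([line], when)))  # [('t1', 'step-a', True)]
```

For a real export, pass an open file object as `lines`.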

## References

Microsoft documentation for the limits, steps, and file locations on this page.

<ol>
  <li>↑ [a](#cite-ref-1-a) [b](#cite-ref-1-b) “[Excel not responding, hangs, freezes or stops working](https://support.microsoft.com/en-us/excel/excel-not-responding-hangs-freezes-or-stops-working)”. *Microsoft Support*. “If you try to perform other actions while Excel is in use, Excel may not respond.” The page also lists whole-column references, many hidden objects, excessive styles, and large numbers of shapes as causes of slowness.</li>
  <li>[↑](#cite-ref-2) “[Refresh an external data connection in Excel](https://support.microsoft.com/en-us/office/refresh-an-external-data-connection-in-excel-1524175f-777a-48fc-8fc7-c8514b984440)”. *Microsoft Support*.</li>
  <li>↑ [a](#cite-ref-3-a) [b](#cite-ref-3-b) [c](#cite-ref-3-c) [d](#cite-ref-3-d) [e](#cite-ref-3-e) “[Resource limits and performance optimization for Office Add-ins](https://learn.microsoft.com/en-us/office/dev/add-ins/concepts/resource-limits-and-performance-optimization)”. *Microsoft Learn*.</li>
  <li>↑ [a](#cite-ref-4-a) [b](#cite-ref-4-b) “[Avoid using the context.sync method in loops](https://learn.microsoft.com/en-us/office/dev/add-ins/concepts/correlated-objects-pattern)”. *Microsoft Learn*. “Office supports no more than 50 batch jobs in the queue. Any more triggers errors.”</li>
  <li>[↑](#cite-ref-5) “[File size limits for workbooks in SharePoint](https://support.microsoft.com/en-us/office/file-size-limits-for-workbooks-in-sharepoint-9e5bc6f8-018f-415a-b890-5452687b325e)”. *Microsoft Support*.</li>
  <li>[↑](#cite-ref-6) “[Large Address Aware capability change for Excel](https://learn.microsoft.com/en-us/troubleshoot/microsoft-365-apps/excel/laa-capability-change)”. *Microsoft Learn*.</li>
  <li>↑ [a](#cite-ref-7-a) [b](#cite-ref-7-b) “[Locate and reset the last cell on a worksheet](https://support.microsoft.com/en-us/excel/locate-and-reset-the-last-cell-on-a-worksheet)”. *Microsoft Support*.</li>
  <li>↑ [a](#cite-ref-8-a) [b](#cite-ref-8-b) “[Tips for improving Excel's performance](https://support.microsoft.com/en-us/excel/tips-for-improving-excel-s-performance)”. *Microsoft Support*. The page advises opening Excel in a new instance when several workbooks in one instance run out of memory.</li>
  <li>[↑](#cite-ref-9) “[Check Workbook Statistics](https://support.microsoft.com/en-us/office/check-workbook-statistics-afa12d4b-9584-4826-99a8-33228467e006)”. *Microsoft Support*.</li>
  <li>↑ [a](#cite-ref-10-a) [b](#cite-ref-10-b) “[Cleanup cells in your workbook](https://support.microsoft.com/en-us/office/cleanup-cells-in-your-workbook-edcc579f-b82f-495b-8d31-e786cd11717b)”. *Microsoft Support*.</li>
  <li>↑ [a](#cite-ref-11-a) [b](#cite-ref-11-b) [c](#cite-ref-11-c) “[Clean up an Excel workbook so that it uses less memory](https://learn.microsoft.com/en-us/troubleshoot/microsoft-365-apps/excel/clean-workbook-less-memory)”. *Microsoft Learn*.</li>
  <li>[↑](#cite-ref-12) “[Excel performance: Tips for optimizing performance obstructions](https://learn.microsoft.com/en-us/office/vba/excel/concepts/excel-performance/excel-tips-for-optimizing-performance-obstructions)”. *Microsoft Learn*. “You should always use the SUMIFS, COUNTIFS, and AVERAGEIFS functions instead of array formulas where you can because they are much faster to calculate.”</li>
  <li>[↑](#cite-ref-13) “[Excel performance: Improving calculation performance](https://learn.microsoft.com/en-us/office/vba/excel/concepts/excel-performance/excel-improving-calculation-performance)”. *Microsoft Learn*. “A volatile function is always recalculated at each recalculation even if it does not seem to have any changed precedents.”</li>
  <li>↑ [a](#cite-ref-14-a) [b](#cite-ref-14-b) “[Change formula recalculation, iteration, or precision in Excel](https://support.microsoft.com/en-us/office/change-formula-recalculation-iteration-or-precision-in-excel-73fc7dac-91cf-4d36-86e8-67124f6bcce4)”. *Microsoft Support*. The page covers the Manual and Automatic except for Data Tables options, the desktop and web scope, and the "Recalculate workbook before saving" setting that Manual turns on.</li>
  <li>[↑](#cite-ref-15) “[How Excel determines the current mode of calculation](https://learn.microsoft.com/en-us/troubleshoot/microsoft-365-apps/excel/current-mode-of-calculation)”. *Microsoft Learn*. “Changing the calculation mode of one open document changes the mode for all open documents.”</li>
  <li>↑ [a](#cite-ref-16-a) [b](#cite-ref-16-b) [c](#cite-ref-16-c) “[Reduce the file size of your PowerPoint presentations](https://support.microsoft.com/en-us/powerpoint/reduce-the-file-size-of-your-powerpoint-presentations)”. *Microsoft Support*. “if you delete the cropped picture data, you won't be able to restore it.” Discarded editing data also cannot be restored.</li>
  <li>[↑](#cite-ref-17) “[Compress your media files](https://support.microsoft.com/en-us/powerpoint/compress-your-media-files)”. *Microsoft Support*.</li>
  <li>↑ [a](#cite-ref-18-a) [b](#cite-ref-18-b) “[Help protect your files in case of a crash](https://support.microsoft.com/en-us/office/collab-files/help-protect-your-files-in-case-of-a-crash)”. *Microsoft Support*.</li>
  <li>[↑](#cite-ref-19) “[Recover an earlier version of an Office file](https://support.microsoft.com/en-us/office/collab-files/recover-an-earlier-version-of-an-office-file)”. *Microsoft Support*.</li>
  <li>[↑](#cite-ref-20) “[perfmon](https://learn.microsoft.com/en-us/windows-server/administration/windows-commands/perfmon)”. *Microsoft Learn*. “/rel | Starts the Reliability Monitor.”</li>
  <li>[↑](#cite-ref-21) “[Troubleshoot application or service crashing behavior](https://learn.microsoft.com/en-us/troubleshoot/windows-server/performance/troubleshoot-application-service-crashing-behavior)”. *Microsoft Learn*. “The Event ID 1000 with the Error level is the actual application crashing event.”</li>
  <li>[↑](#cite-ref-22) “[Excel freeze: Application Hang error](https://learn.microsoft.com/en-us/answers/questions/5132051/excel-freeze-application-hang-error)”. *Microsoft Q\&A*. This is a community answer. Microsoft has no official page that names event 1002.</li>
  <li>[↑](#cite-ref-23) “[Troubleshooting a failover cluster using Windows Error Reporting](https://learn.microsoft.com/en-us/windows-server/failover-clustering/troubleshooting-using-wer-reports)”. *Microsoft Learn*. “Windows Error Reporting Reports are stored in %ProgramData%\Microsoft\Windows\WER”. The per-user folder comes from “[Windows Error Reporting (WER) for developers](https://learn.microsoft.com/en-us/archive/blogs/oanapl/windows-error-reporting-wer-for-developers)”. *Microsoft Learn, archived*. “The reports are usually saved at %localAppData%\Microsoft\Windows\WER”.</li>
  <li>[↑](#cite-ref-24) “[Troubleshooting Office files and custom solutions with the telemetry log](https://learn.microsoft.com/en-us/office/client-developer/shared/troubleshooting-office-files-and-custom-solutions-with-the-telemetry-log)”. *Microsoft Learn*. The page lists the add-in events "Add-in used too much CPU" and "Add-in encountered runtime error".</li>
  <li>[↑](#cite-ref-25) “[Deploy Office Telemetry Dashboard](https://learn.microsoft.com/en-us/office/compatibility/deploy-telemetry-dashboard)”. *Microsoft Learn*. “By default, data collection is disabled in Office.” The page gives the `%localappdata%\Microsoft\Office\16.0\Telemetry` path and the `EnableLogging` setting.</li>
  <li>[↑](#cite-ref-26) “[Removal of Office Telemetry Dashboard from Microsoft 365 Apps for enterprise](https://learn.microsoft.com/en-us/office/compatibility/telemetry-dashboard-removal)”. *Microsoft Learn*. “Office Telemetry Log isn't being removed and is still available on client devices running Windows.”</li>
</ol>