# Use Claude for PowerPoint
Source: https://claude.com/docs/office-agents/powerpoint

A PowerPoint add-in that integrates Claude into your presentation workflow, for Pro, Max, Team, and Enterprise plans.

> [!WARNING]
>
> After the September and October 2026 Microsoft 365 updates on Windows, some
> users are missing their chat history and uploaded skills in the Claude add-in.
> Anthropic is working with Microsoft to solve this issue. In the meantime, see
> [what you and your IT team can do](/docs/office-agents/data-storage#chat-history-and-skills-missing-after-a-microsoft-365-update-on-windows).

Claude for PowerPoint is an add-in that brings Claude into PowerPoint.
Build decks from scratch, edit specific slides without regenerating
everything, convert bullets into diagrams and native charts, and iterate
on feedback while preserving template compliance.

> [!NOTE]
>
> Claude for PowerPoint is generally available to Pro, Max,
> Team, and Enterprise plans.

## What you can do

With Claude for PowerPoint, you can:

* Build new slides using your existing client or corporate templates.
* Make pinpoint edits to specific slides without regenerating entire
  decks.
* Generate full deck structures from natural language descriptions.
* Convert bullets into diagrams and native PowerPoint charts.
* Pull external context through connectors.
* Iterate on feedback while preserving formatting and template
  compliance.

## Get started with Claude for PowerPoint

### Supported versions

Claude for PowerPoint runs on the following PowerPoint builds.

* PowerPoint on the web
* PowerPoint on Windows with a Microsoft 365 subscription, build 16.0.13127.20296 or later
* PowerPoint on Mac, version 16.46 or later

Claude for PowerPoint on Mac also needs macOS 13.3 or later. On earlier versions
of macOS, use PowerPoint on the web in a current browser.
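
If you need to check an inventory of devices against these minimums,
compare versions numerically rather than as text, because "16.100" sorts
before "16.46" as a string. The following is a minimal sketch. The
thresholds come from this section, while the function names, parameters,
and platform labels are hypothetical.

```python
# Minimums taken from the supported versions list.
MIN_WINDOWS_BUILD = "16.0.13127.20296"
MIN_MAC_VERSION = "16.46"
MIN_MACOS = "13.3"


def parse(version: str) -> tuple[int, ...]:
    """Split a dotted version into integers for numeric comparison."""
    return tuple(int(part) for part in version.split("."))


# Hypothetical helper: the platform labels and parameters are assumptions.
def is_supported(
    platform: str,
    app_version: str = "0",
    os_version: str = "0",
    has_m365_subscription: bool = False,
) -> bool:
    if platform == "web":
        return True
    if platform == "windows":
        # Windows needs both a subscription and a recent enough build.
        new_enough = parse(app_version) >= parse(MIN_WINDOWS_BUILD)
        return has_m365_subscription and new_enough
    if platform == "mac":
        # Mac needs both a recent PowerPoint and a recent macOS.
        app_ok = parse(app_version) >= parse(MIN_MAC_VERSION)
        os_ok = parse(os_version) >= parse(MIN_MACOS)
        return app_ok and os_ok
    # Any platform not on the list is treated as unsupported.
    return False
```

For example, a Mac running PowerPoint 16.100 on macOS 13.2 fails the
check because of the operating system, not the PowerPoint version.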

### Install for yourself

**1. Open the marketplace listing**

Go to the [Claude for Microsoft 365 listing on Microsoft AppSource](https://marketplace.microsoft.com/en-us/product/office/WA200010725?tab=Overview).

**2. Install the add-in**

Select "Get it now" to install.

**3. Sign in**

Open PowerPoint, activate the add-in, and sign in with your Claude
account.

### Deploy to your organization

Organization admins can deploy Claude for PowerPoint through the
Microsoft 365 Admin Center.

**1. Allow Office Store access**

In the [Microsoft 365 Admin Center](https://admin.microsoft.com), go
to Settings, Org Settings, User owned apps and services, and turn on
["Let users access the Office Store"](https://learn.microsoft.com/en-us/microsoft-365/admin/manage/manage-addins-in-the-admin-center).

**2. Open Integrated apps**

Go to Settings, Integrated apps, Add-ins.

**3. Find the add-in**

Search for "Claude for Microsoft 365" in Microsoft AppSource.

**4. Deploy**

Assign the add-in to your organization or to specific users or
groups. Share [Microsoft's deployment guide](https://learn.microsoft.com/en-us/microsoft-365/admin/manage/manage-deployment-of-add-ins)
with your team for activation steps.

> [!NOTE]
>
> If your organization uses Microsoft Entra Privileged Identity
> Management (PIM) for admin roles, the Integrated apps page does not
> recognize roles activated through PIM, so deployment fails. This is a
> [known Microsoft issue](https://learn.microsoft.com/en-us/office/dev/add-ins/resources/resources-office-add-in-known-issues),
> tracking ID 11126536. To work around it, deploy from an admin account
> with the required role assigned as permanently active rather than
> PIM-eligible. See
> [Microsoft's troubleshooting guidance](https://learn.microsoft.com/en-us/troubleshoot/microsoft-365/admin/miscellaneous/cannot-deploy-add-in-integrated-apps-menu).
> Individual users can still
> [install the add-in themselves](#install-for-yourself).

After deployment, users activate the Claude add-in from Tools, Add-ins
on Mac, or from Home, Add-ins on Windows, then sign in and start working.

> [!WARNING]
>
> Organizations that have disabled "Let users access the Office Store" may
> find that admin-deployed add-ins don't appear for users. To work around
> this, deploy using the manifest XML file described below.

### Deploy with a custom manifest

If you are an IT administrator deploying to multiple users and the
Office Store is disabled, follow these steps.

**1. Download the manifest**

Download the [custom manifest XML file](https://pivot.claude.ai/manifest-powerpoint.xml)
and save it to a secure location.

**2. Open the Admin Center**

Go to [https://admin.microsoft.com](https://admin.microsoft.com),
sign in, and open Settings, Integrated apps.

**3. Upload the custom add-in**

Select "Upload custom apps", choose "Office Add-in", then
"I have a manifest file on this device". Upload the manifest.

**4. Assign users**

Choose the entire organization, specific users, specific groups, or only
yourself for admin testing.

**5. Deploy**

Review settings and select "Deploy". The add-in can take up to 72
hours to appear for the users you assigned, and they may need to
restart PowerPoint to see it.

After deployment, users see Claude in PowerPoint's Home ribbon and sign
in with their Claude credentials on first use.
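
Before uploading, it can help to confirm that the saved file is really
an add-in manifest and not, for example, a proxy sign-in page. This
minimal sketch assumes the file follows the standard Office add-in XML
manifest schema, in which PowerPoint is declared as the `Presentation`
host. The URL comes from the download step, and the function names are
hypothetical.

```python
import urllib.request
import xml.etree.ElementTree as ET

MANIFEST_URL = "https://pivot.claude.ai/manifest-powerpoint.xml"

# Assumption: the manifest uses the standard Office add-in XML namespace.
NS = {"o": "http://schemas.microsoft.com/office/appforoffice/1.1"}


# Hypothetical helper.
def manifest_hosts(data: bytes) -> list[str]:
    """Return the declared hosts. Raises ET.ParseError on malformed XML."""
    root = ET.fromstring(data)
    return [host.get("Name", "") for host in root.findall("o:Hosts/o:Host", NS)]


# Hypothetical helper.
def download_manifest(path: str) -> None:
    """Save the manifest only if it declares the PowerPoint host."""
    with urllib.request.urlopen(MANIFEST_URL) as response:
        data = response.read()
    if "Presentation" not in manifest_hosts(data):
        raise ValueError("File does not declare the PowerPoint host")
    with open(path, "wb") as output:
        output.write(data)
```

Calling `download_manifest("manifest-powerpoint.xml")` writes nothing if
the check fails, so an unexpected response is not saved by mistake.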

### Connect through a third-party platform

If your organization routes AI traffic through Amazon Bedrock, Google Cloud
Vertex AI, Microsoft Foundry, or an LLM gateway, your admin can deploy
the add-in without individual Claude accounts. See
[Use Claude for M365 with third-party platforms](/docs/office-agents/third-party-platforms).

## Key features

### Build from templates

Start with a client or corporate template already loaded. Describe what
you need, and Claude reads the template and generates slides that follow
its formatting rules, using the layouts, fonts, and colors from the
slide master.

Example prompts:

* "Create a market sizing section, 3 slides covering TAM, SAM, SOM with
  supporting visuals."
* "Add an executive summary slide using the one-column content layout."

### Edit existing slides

Select a slide and tell Claude what to change. Claude makes edits while
preserving formatting and surrounding context.

Example prompts:

* "Simplify the text on this slide."
* "Add a chart showing the quarterly trend."
* "Restructure the storyline across slides 4 to 7."

### Generate full decks

Open a blank deck and describe your goal. Claude builds a draft with
logical structure and professional defaults, which you can refine.

Example prompts:

* "Create a 10-slide deck walking through our market entry hypotheses."
* "Build an internal project update presentation with timeline and next
  steps."

### Create native charts and diagrams

Convert bullet points into professional visuals such as diagrams, process
flows, or editable native PowerPoint charts. Claude produces visuals you
can edit directly, not static images.

Example prompts:

* "Turn these bullets into a process flow diagram."
* "Create a bar chart comparing Q1 to Q4 performance."

### Template awareness

Claude reads the slide master, layouts, fonts, and color scheme in your
deck and uses them when generating or editing slides. It aims to
maintain template compliance without introducing off-brand elements.
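
Knowing the layout names in a template makes it easier to ask for a
specific layout in a prompt. This minimal sketch lists them from a saved
`.pptx` or `.potx` file, assuming the layouts are stored at the usual
`ppt/slideLayouts/` path. It illustrates the file format, not how the
add-in reads your deck, and the function name is hypothetical.

```python
import re
import xml.etree.ElementTree as ET
import zipfile

P = "{http://schemas.openxmlformats.org/presentationml/2006/main}"


# Hypothetical helper. `template` is a path or a binary file object.
def layout_names(template) -> list[str]:
    names = []
    with zipfile.ZipFile(template) as archive:
        for part in archive.namelist():
            # Assumption: layouts live at the conventional part path.
            if not re.fullmatch(r"ppt/slideLayouts/slideLayout\d+\.xml", part):
                continue
            root = ET.fromstring(archive.read(part))
            # The layout's display name is stored on the cSld element.
            common = root.find(P + "cSld")
            if common is not None and common.get("name"):
                names.append(common.get("name"))
    return sorted(names)
```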

## Connectors and Skills

Claude for PowerPoint supports connectors for pulling external context
into your deck, and Skills for applying reusable task recipes. See
[Connectors and Skills](/docs/office-agents/connectors-and-skills) for
details.

## Set persistent instructions

Open Settings in the add-in sidebar and use the Instructions field to
set preferences that apply to every conversation in PowerPoint.
Instructions are useful for brand guidelines such as "always use
one-line bullets" or "use the blue accent color for highlights",
preferred slide structure, or recurring context about your workflow.

Instructions you set in PowerPoint apply only to PowerPoint. They are
separate from the Instructions you set in Excel or Word.

## Work across M365 apps

Claude for PowerPoint shares context with Claude for Excel, Word, and
Outlook, so a single conversation can span your open deck, workbook,
document, and inbox. See
[Work across M365 apps](/docs/office-agents/work-across-apps).

## Context and session management

The add-in handles long sessions for you so a single conversation can
span an entire workflow.

* **Auto-compaction**: longer conversations are automatically compacted
  into new conversations to avoid running out of context. See
  [Understanding usage and length limits](https://support.claude.com/en/articles/11647753-understanding-usage-and-length-limits).

Your use of Claude for PowerPoint is associated with your existing
Claude account and is subject to the same usage limits.

## Models available

Claude for M365 offers a curated subset of Claude models, chosen because
they work best for Office tasks. As a result, the list in the add-in can
be shorter than the list in Claude.ai. Your organization's model
access settings also apply, and a model appears here only if your role
permits it. See
[Manage model access for your organization](https://support.claude.com/en/articles/15694740-manage-model-access-for-your-organization)
for how those settings interact with each product. If you connect
through Amazon Bedrock, Google Cloud Vertex AI, Microsoft Foundry, or an
LLM gateway, the available models come from that platform and your
admin's configuration instead of your Claude.ai model access settings.
See [Use Claude for M365 with third-party platforms](/docs/office-agents/third-party-platforms)
for details.
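
These rules can be summarized as a small selection function. This is a
minimal sketch of the behavior described in this section, not the
add-in's implementation. The function, parameters, and model names are
hypothetical placeholders.

```python
from typing import Optional


# Hypothetical helper: all names here are illustrative assumptions.
def visible_models(
    curated: set[str],
    allowed_for_role: set[str],
    platform_models: Optional[set[str]] = None,
) -> set[str]:
    if platform_models is not None:
        # Third-party platform: the list comes from the platform and the
        # admin's configuration, so Claude.ai settings are not consulted.
        return set(platform_models)
    # Claude account: a model must be curated and permitted for the role.
    return curated & allowed_for_role


# Placeholder model names.
curated = {"model-a", "model-b"}
allowed = {"model-b", "model-c"}
print(visible_models(curated, allowed))  # {'model-b'}
```

In this example, `model-c` is permitted for the role but not curated, and
`model-a` is curated but not permitted, so neither appears.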

## Data handling

Inputs and outputs are deleted on the backend within 30 days of receipt
or generation, except in cases outlined in
[How long do you store my organization's data?](https://privacy.claude.com/en/articles/7996866-how-long-do-you-store-my-organization-s-data).
Data is cached for a number of hours after deletion so users can access
context in recently closed presentations.

Chat history is stored locally in your browser using IndexedDB. It is
not synced across devices and can be cleared from Settings at any time.
Reinstalling the add-in or switching between Claude add-ins does not
remove it. When you open the Claude pane in a presentation where you have
used it before, the pane reopens your most recent conversation in that
presentation and shows a notice; select New chat to start a fresh one. In
a copy of the presentation, or in the same presentation under another name
or folder, the pane offers that conversation rather than reopening it;
select Continue to reopen it. See
[Data storage and retention](/docs/office-agents/data-storage) for where
chat history is stored on disk and how long it is kept.
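
The pane's behavior on open, when there is an earlier conversation,
reduces to a short decision. This minimal sketch restates it, with
hypothetical names throughout.

```python
# Hypothetical helper that restates the behavior described above.
def pane_action(same_name_and_folder: bool) -> str:
    if same_name_and_folder:
        # Reopened automatically; the user can select New chat instead.
        return "reopen with notice"
    # Copied, renamed, or moved: the user selects Continue to reopen it.
    return "offer conversation"
```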

When you sign in with a Claude account and connect directly to
Anthropic, the add-in sends your conversations to Anthropic, including
the content Claude reads from your presentation and any files you
attach. Clearing chat history removes only the copy in your browser. It
does not delete the messages or attached files that Anthropic keeps.

Claude for PowerPoint does not inherit any custom data retention settings
your organization has set. Activity is not included in Enterprise audit
logs, which are a separate feature from the Compliance API. For
Enterprise organizations with the
[Compliance API](https://platform.claude.com/docs/en/manage-claude/compliance-api)
enabled, Claude for PowerPoint sessions are included in the Compliance
API. This coverage requires no additional setup: the same Compliance
Access Keys apply.

## Sensitivity labels

On Enterprise plans, your organization can block Microsoft Purview
sensitivity labels in Claude. When blocking is on, Claude does not work
with a presentation that has a blocked label and does not upload an
attached file that has one. If Claude cannot read a presentation's
label, it does not work with that presentation either. See
[Block documents and email by sensitivity label](/docs/office-agents/sensitivity-labels).
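
For presentations, this rule fails closed: an unreadable label is treated
like a blocked one. The following minimal sketch restates the rule and is
not the add-in's implementation. The function, parameters, and label
names are hypothetical.

```python
# Hypothetical helper: names and label values are illustrative.
def can_use_presentation(
    blocking_on: bool,
    blocked_labels: set[str],
    label_readable: bool,
    label: str,
) -> bool:
    if not blocking_on:
        return True
    if not label_readable:
        # Fail closed: refuse when the label cannot be read.
        return False
    return label not in blocked_labels
```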

## Current limitations

Claude for PowerPoint is not recommended for:

* Final client deliverables without human review.
* Presentations containing highly sensitive or regulated data without
  proper controls.
* Replacing your judgment on design and narrative flow.

### Unsupported versions

The add-in does not run on these PowerPoint versions.

* PowerPoint 2016 and 2019 perpetual or volume license.
* PowerPoint on iPad.
* PowerPoint on Android.
* Older builds of Microsoft 365 PowerPoint that do not support
  SharedRuntime. See [Supported versions](#supported-versions) for the
  minimum builds.

## Prompt injection risk

> [!WARNING]
>
> Only use Claude for PowerPoint with trusted files. Files from external
> sources can contain hidden instructions that manipulate the add-in into
> extracting data, modifying records, or performing destructive actions.

External files such as downloaded templates, vendor files, collaborative
documents, and data imports can contain prompt injections that try to
trick Claude into taking unintended actions. Testing has identified
scenarios where Claude for PowerPoint can be manipulated to extract
sensitive information, modify critical data, or perform destructive
actions if allowed to act without verification.

When Claude proposes a risky operation, you are asked to confirm before
it runs. Review confirmations carefully, especially for files from
external sources.
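
Hidden slides and speaker notes are two places where text is easy to
miss when you skim an external deck. This minimal sketch extracts that
text from a saved `.pptx` file so you can read it yourself. It assumes
the usual part paths, the function name is hypothetical, and it is a
review aid rather than a prompt injection detector.

```python
import re
import xml.etree.ElementTree as ET
import zipfile

A = "{http://schemas.openxmlformats.org/drawingml/2006/main}"


# Hypothetical helper. `pptx` is a path or a binary file object.
def easy_to_miss_text(pptx) -> dict[str, str]:
    found = {}
    with zipfile.ZipFile(pptx) as archive:
        for part in archive.namelist():
            # Assumption: slides and notes use the conventional part paths.
            is_slide = re.fullmatch(r"ppt/slides/slide\d+\.xml", part)
            is_notes = re.fullmatch(r"ppt/notesSlides/notesSlide\d+\.xml", part)
            if not (is_slide or is_notes):
                continue
            root = ET.fromstring(archive.read(part))
            # Skip visible slides; hidden ones set the show attribute to false.
            if is_slide and root.get("show") not in ("0", "false"):
                continue
            text = " ".join(node.text or "" for node in root.iter(A + "t")).strip()
            if text:
                found[part] = text
    return found
```

An empty result does not mean the file is safe. Text can also sit in
comments, alt text, or off-slide shapes, which this sketch does not cover.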

## Best practices

Follow these guidelines to use Claude for PowerPoint safely and
effectively.

* Always review changes before finalizing your work.
* Start with your template already applied before asking Claude to
  generate content.
* Be specific about what you want changed. Claude can target individual
  slides or elements.
* Verify that outputs match your organization's brand guidelines.

## Example use cases

### Consulting deliverables

Prompts that produce client-ready sections and summaries.

* "Build a market sizing section with TAM, SAM, SOM slides."
* "Create a competitive landscape slide comparing 4 players."
* "Summarize these survey results."

### Iterative refinement

Prompts that tighten or restructure an existing deck.

* "Simplify the text on slide 3, it's too dense."
* "Combine slides 5 and 6 into a single summary."
* "Make the recommendations section more visual."

### Data visualization

Prompts that turn raw data into native charts and diagrams.

* "Convert these bullet points into a process flow."
* "Create a bar chart from this data table."
* "Add a pie chart showing market share breakdown."

### Deck restructuring

Prompts that reorder slides or add structural slides.

* "Reorder slides to lead with recommendations first."
* "Add transition slides between each major section."
* "Create an agenda slide that reflects the current structure."