# Block documents and email by sensitivity label
Source: https://claude.com/docs/office-agents/sensitivity-labels

How Claude for Excel, PowerPoint, Word, and Outlook handle documents and email that have a Microsoft Purview sensitivity label your organization blocks.

Your organization can choose Microsoft Purview sensitivity labels that
Claude for Excel, PowerPoint, Word, and Outlook do not work with. While a
document or email has a blocked label, Claude does not read it, and the
task pane shows a message instead.

> [!NOTE]
>
> Sensitivity label blocking is available on Enterprise plans. It applies when
> you sign in with an account in your Claude organization. If your
> organization manages the add-ins from the Enterprise Admin Console, set
> document access policies on the console's Office Agents page instead. See
> [Change settings or turn off sign-in](/docs/office-agents/admin-console#change-settings-or-turn-off-sign-in).
> If you connect through Amazon Bedrock, Google Cloud Vertex AI,
> Microsoft Foundry, an API key, or a gateway, use `access_policies` instead. See
> [Admin feature controls](/docs/office-agents/third-party-platforms#admin-feature-controls).

## Set up label blocking

Owners and Primary Owners connect their Microsoft Entra tenant and choose
the labels in Claude Organization settings. One list covers the add-ins and
the Microsoft 365 connector. See
[Block files and email from Claude by sensitivity label](https://support.claude.com/en/articles/18549037)
for the steps.

To check email labels in Outlook, a Microsoft 365 admin must also
[grant Microsoft Graph consent](/docs/office-agents/outlook#grant-microsoft-graph-consent).
Have the admin grant consent before you block a label. Otherwise, received
email shows "Can't check this email's label".

The add-ins block labels for members who are signed in with an account in
the Claude organization that chose the labels. If another Claude organization
has also connected your tenant, the add-ins block the labels that either
organization chose.
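
In effect, the blocked list for a shared tenant behaves like the union of each
organization's list. This is a minimal sketch of that rule, not the add-ins'
code. The function name, organization names, and label names are hypothetical.

```python
def effective_blocked_labels(lists_by_org: dict[str, set[str]]) -> set[str]:
    """Return every label blocked by any organization connected to the tenant."""
    blocked: set[str] = set()
    for labels in lists_by_org.values():
        blocked |= labels  # A label blocked by either organization is blocked.
    return blocked


# Hypothetical organizations and label names, for illustration only.
lists = {
    "org-a": {"confidential"},
    "org-b": {"confidential", "highly-confidential"},
}
print(sorted(effective_blocked_labels(lists)))
# ['confidential', 'highly-confidential']
```

Under this rule, removing a label from your own list does not unblock it if
the other organization still blocks it.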

If an add-in was already open when your organization blocked its first label,
it does not check labels until you reopen it. After later changes to the
list, wait 15 minutes, then reload the add-in. If the document is open,
reopen it too.
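
These timing rules can be sketched as a small helper that picks the next
step. The 15-minute wait comes from this page. The function name, its
parameters, and the times are hypothetical.

```python
from datetime import datetime, timedelta

WAIT = timedelta(minutes=15)  # Wait after a change to the list.


def next_step(opened_at: datetime, first_block_at: datetime,
              last_change_at: datetime, now: datetime) -> str:
    """Hypothetical helper: what to do so the add-in uses the current list."""
    if opened_at < first_block_at:
        # The add-in was open before the first label was blocked.
        return "reopen the add-in"
    ready_at = last_change_at + WAIT
    if now < ready_at:
        return f"wait until {ready_at:%H:%M}"
    return "reload the add-in and reopen the document"


# Hypothetical times: first label blocked at 09:00, list changed at 14:00.
first = datetime(2025, 1, 6, 9, 0)
change = datetime(2025, 1, 6, 14, 0)
opened = datetime(2025, 1, 6, 10, 0)
print(next_step(opened, first, change, datetime(2025, 1, 6, 14, 5)))
# wait until 14:15
```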

## Check that blocking works

Prepare a Word, Excel, or PowerPoint file with a blocked label that does not
apply encryption, and an email with a blocked label sent from another
account. Allow a few minutes after you label them, and 15 minutes after you
change the list.

Open the file, then select the email. In both cases, the task pane shows
that Claude is unavailable. Next, open a different document and attach the
labeled file in the task pane. The file is not uploaded.
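
If the test does not behave as expected, it can help to confirm that the file
is unencrypted and carries a label. This is a minimal sketch, assuming the
label is stored in one of two common places: an `MSIP_Label_<GUID>_Enabled`
property in `docProps/custom.xml`, or a label element in
`docMetadata/LabelInfo.xml`. Those locations and the `label_ids` function are
assumptions for illustration. This page does not describe how Claude reads
the label.

```python
import io
import re
import xml.etree.ElementTree as ET
import zipfile

# Encrypted Office files and Office 97-2003 files start with this OLE signature.
OLE_SIGNATURE = bytes.fromhex("D0CF11E0A1B11AE1")
# Assumption: label metadata uses this custom property name.
ENABLED = re.compile(r"MSIP_Label_([0-9a-fA-F-]{36})_Enabled")


def label_ids(data: bytes) -> set[str]:
    """Hypothetical helper: return label GUIDs found in an Office file."""
    if data.startswith(OLE_SIGNATURE):
        raise ValueError("encrypted or Office 97-2003 file")
    found: set[str] = set()
    with zipfile.ZipFile(io.BytesIO(data)) as package:
        names = set(package.namelist())
        if "docProps/custom.xml" in names:
            for prop in ET.fromstring(package.read("docProps/custom.xml")):
                match = ENABLED.fullmatch(prop.get("name", ""))
                value = "".join(prop.itertext()).strip().lower()
                if match and value == "true":
                    found.add(match.group(1).lower())
        # Assumption: some files keep labels in this part instead.
        if "docMetadata/LabelInfo.xml" in names:
            for label in ET.fromstring(package.read("docMetadata/LabelInfo.xml")):
                if label.get("enabled") == "1" and label.get("removed") != "1":
                    found.add(label.get("id", "").strip("{}").lower())
    return found
```

Pass the file's bytes to `label_ids`. A `ValueError` suggests the file is not
suitable for this test, and an empty set suggests the label was not saved to
the file.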

## Excel, PowerPoint, and Word

Claude reads the label from the document on your device.

| You see | What it means | What to do |
| - | - | - |
| "Claude is unavailable for this document" | The document has a blocked label. | Use a different document, or ask your admin. |
| "Can't verify this document" | Claude cannot read the document's label, for example because the document is password-protected. | Select "Try again" if the screen has it. On the web, open the document in the desktop app. Otherwise, use a different document or ask your admin. |
| "Can't check your organization's policy" | Claude could not load your organization's list, and this device already knows that your organization blocks labels. | Check your connection, then select "Try again". |
| "Restricted by your organization's access policy and not uploaded" | The file you attached has a blocked label, or its label cannot be read. | Attach a different file. |
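
The first three messages can be modeled as one decision about the open
document. This is a minimal sketch, not the add-ins' code. The message text
comes from the table. The function, its parameters, the label name, and the
order of the checks are assumptions.

```python
from typing import Optional


def pane_message(label: Optional[str], label_readable: bool,
                 blocked: Optional[set[str]],
                 device_knows_org_blocks: bool) -> Optional[str]:
    """Hypothetical model: return the pane message, or None if Claude works."""
    if blocked is None:  # The organization's list could not be loaded.
        if device_knows_org_blocks:
            return "Can't check your organization's policy"
        return None  # Claude may work with the document until the list loads.
    if not blocked:
        return None  # Assumption: an empty list means nothing is checked.
    if not label_readable:
        return "Can't verify this document"
    if label in blocked:
        return "Claude is unavailable for this document"
    return None


# "confidential" is a hypothetical label name.
print(pane_message("confidential", True, {"confidential"}, True))
# Claude is unavailable for this document
```

In this model, an unreadable label stops Claude in the same way a blocked
label does. Only the message differs.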

Claude checks the label of the document you have open, and of any file you
attach that is a PDF or in a current Office format. While your organization
blocks at least one label:

* Office 97-2003 files and encrypted files cannot be attached.
* Encrypted documents in Word and Excel for the web are blocked because
  Office for the web does not let Claude read the label. Open them in the
  desktop app.
* A label you apply while the pane is open takes effect when you return to
  the pane or reload it.
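
The rules for files you attach in the pane can be sketched as follows. The
function, its parameters, the label name, and the extension sets are
assumptions, and the sets list only the most common extensions.

```python
from pathlib import PurePath
from typing import Optional

# Assumption: illustrative, incomplete extension sets.
LEGACY = {".doc", ".xls", ".ppt"}               # Office 97-2003
CHECKED = {".docx", ".xlsx", ".pptx", ".pdf"}   # Current Office formats and PDF


def can_attach(name: str, blocked: set[str], label: Optional[str] = None,
               label_readable: bool = True, encrypted: bool = False) -> bool:
    """Hypothetical model of whether label blocking lets a file upload."""
    if not blocked:
        return True  # The restrictions apply only while a label is blocked.
    extension = PurePath(name).suffix.lower()
    if extension in LEGACY or encrypted:
        return False  # Rejected regardless of label.
    if extension in CHECKED:
        return label_readable and label not in blocked
    return True  # Other file types have no label check of their own.


blocked_labels = {"confidential"}  # Hypothetical label name.
print(can_attach("plan.docx", blocked_labels, label="confidential"))  # False
print(can_attach("plan.doc", blocked_labels))                         # False
print(can_attach("notes.txt", blocked_labels))                        # True
```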

## Outlook

Claude reads a received email's label through Microsoft Graph, and a
draft's label from Outlook.

| You see | What it means | What to do |
| - | - | - |
| "Claude is unavailable for this email" | The email or draft has a blocked label. | Select another email, or ask your admin. |
| "Can't check this email's label" | Claude could not read the label, or could not load your organization's list. | Select "Try again" and finish the Microsoft sign-in. If the screen says "This Outlook client doesn't support Microsoft Graph sign-in", update Outlook or use Outlook on the web. Otherwise, ask your admin to check [Microsoft Graph consent](/docs/office-agents/outlook#grant-microsoft-graph-consent). |
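
To see which label an email carries, an admin can look at its internet
headers. This is a minimal sketch, assuming the label appears in an
`msip_labels` header as semicolon-separated `key=value` pairs. The header
format, the function, and the GUID are assumptions for illustration. This
page does not say which Microsoft Graph property Claude reads.

```python
import re

# Assumption: each applied label has a key of this form in the header.
ENABLED = re.compile(r"MSIP_Label_([0-9a-fA-F-]{36})_Enabled")


def email_label_ids(header: str) -> set[str]:
    """Hypothetical helper: return the enabled label GUIDs in the header."""
    ids: set[str] = set()
    for pair in header.split(";"):
        key, _, value = pair.strip().partition("=")
        match = ENABLED.fullmatch(key)
        if match and value.strip().lower() == "true":
            ids.add(match.group(1).lower())
    return ids


GUID = "11111111-2222-3333-4444-555555555555"  # Hypothetical label GUID.
header = f"MSIP_Label_{GUID}_Enabled=True; MSIP_Label_{GUID}_Method=Standard;"
print(email_label_ids(header) == {GUID})  # True
```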

Lists and searches leave out blocked email, and email whose label cannot be
read. While your organization blocks at least one label:

* Claude cannot forward an email that has any attachment, including inline
  images.
* Claude does not read an attached PDF or current-format Office file if its
  label is blocked or cannot be read.
* Searches of the whole mailbox leave out Deleted Items and Junk Email, and
  Claude may not be able to list subfolders.
* In some older versions of Outlook, every draft shows "Can't check this
  email's label". Update Outlook or use Outlook on the web.
* Email in a shared or delegated mailbox shows "Can't check this email's
  label". Claude for Outlook does not support these mailboxes.
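
The search and forward rules can be sketched together. This is an
illustrative model, not the add-in's code. The `Email` type, both functions,
and the sample messages are hypothetical, and the model assumes at least one
label is blocked.

```python
from dataclasses import dataclass
from typing import Optional

SKIPPED_FOLDERS = {"Deleted Items", "Junk Email"}


@dataclass(frozen=True)
class Email:  # Hypothetical type, for illustration only.
    subject: str
    folder: str = "Inbox"
    label: Optional[str] = None
    label_readable: bool = True
    attachments: int = 0  # Includes inline images.


def whole_mailbox_results(matches: list[Email], blocked: set[str]) -> list[Email]:
    """Drop blocked email, unreadable labels, and the skipped folders."""
    return [
        email for email in matches
        if email.folder not in SKIPPED_FOLDERS
        and email.label_readable
        and email.label not in blocked
    ]


def can_forward(email: Email, blocked: set[str]) -> bool:
    """Any attachment prevents a forward, as does a blocked or unreadable label."""
    return (email.attachments == 0
            and email.label_readable
            and email.label not in blocked)


# Hypothetical messages and label name.
matches = [
    Email("Lunch"),
    Email("Budget", label="confidential"),
    Email("Unknown", label_readable=False),
    Email("Old", folder="Deleted Items"),
]
print([e.subject for e in whole_mailbox_results(matches, {"confidential"})])
# ['Lunch']
```

A search can therefore return fewer results in the pane than the same search
returns in Outlook.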

A label change on a draft normally shows in the pane at once. If it does
not, Claude reads the label again the next time you act in the pane.
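
One way to picture this is a pane that normally shows a label change at once
and otherwise rereads the label the next time you act in it. This is a minimal
sketch of that pattern. The class, its methods, and the label name are
hypothetical and are not Outlook APIs.

```python
from typing import Callable, Optional


class DraftPane:  # Hypothetical model, not an Outlook API.
    def __init__(self, read_label: Callable[[], Optional[str]], blocked: set[str]):
        self._read_label = read_label
        self._blocked = blocked
        self.is_blocked = False
        self.refresh()

    def refresh(self) -> None:
        """Read the label and update what the pane shows."""
        self.is_blocked = self._read_label() in self._blocked

    def allow_action(self) -> bool:
        """Fallback path: reread the label the next time you act in the pane."""
        self.refresh()
        return not self.is_blocked


draft: dict[str, Optional[str]] = {"label": None}
pane = DraftPane(lambda: draft["label"], {"confidential"})
draft["label"] = "confidential"  # The label changes and the pane misses it.
print(pane.is_blocked)      # False
print(pane.allow_action())  # False
print(pane.is_blocked)      # True
```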

## What is not covered

Label blocking does not cover these cases:

* **Text in other places**: text you paste or type, and quoted text in a
  reply, forward, or draft, unless that reply, forward, or draft itself has
  a blocked label.
* **Embedded and linked content**: embedded files, links, and formulas or
  fields that point to other files.
* **Subjects when you select several emails**: Claude can see the subjects
  of the emails you select, including blocked ones.
* **Devices without the list**: if the add-in cannot load the list on a
  device that does not yet know your organization blocks labels, for example
  the first time you open the add-in there, Claude may read and work with
  content that has a blocked label until the list loads.
* **Other attachments and files**: images, text files, archives, attached
  emails, and cloud links have no label check of their own. On an email
  that is not blocked, older `.doc`, `.xls`, and `.ppt` attachments are not
  checked either.
* **Calendar items**: meetings and events are not checked.
* **Deliberate workarounds**: label blocking helps prevent accidental use.
  It does not stop someone who deliberately works around it.
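
To estimate the attachment gap, you can list which attachments on an email
that is not blocked have no label check. This is a minimal sketch. The
function, the file names, and the extension set are assumptions, and the set
lists only the most common extensions.

```python
from pathlib import PurePath

# Assumption: illustrative set of PDF and current Office extensions.
CHECKED = {".docx", ".xlsx", ".pptx", ".pdf"}


def unchecked_attachments(names: list[str]) -> list[str]:
    """Hypothetical helper: attachments with no label check of their own."""
    return [n for n in names if PurePath(n).suffix.lower() not in CHECKED]


# Hypothetical attachment names.
names = ["report.pdf", "budget.xls", "photo.png", "bundle.zip", "deck.pptx"]
print(unchecked_attachments(names))
# ['budget.xls', 'photo.png', 'bundle.zip']
```

Note the difference for older formats: an `.xls` file cannot be attached in
the Excel, PowerPoint, or Word pane, but it is not checked when it arrives on
an email that is not blocked.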

> [!WARNING]
>
> When label blocking is enabled, Claude is restricted from files that have
> the blocked Purview labels, even if the user normally has access to them.
> Not all files or surfaces are covered, so this setting should not replace
> your organization's own access controls.
> [Learn more](https://support.claude.com/en/articles/18549037)

## Related

These pages cover the add-ins, security, and storage in more detail:

* [Use Claude for Outlook](/docs/office-agents/outlook)
* [Security, admin auditability, and analytics](/docs/office-agents/enterprise-readiness)
* [Data storage and retention](/docs/office-agents/data-storage)
* [Block files and email from Claude by sensitivity label](https://support.claude.com/en/articles/18549037)