# Use Claude for M365 with third-party platforms
Source: https://claude.com/docs/office-agents/third-party-platforms

Deploy the Office add-ins through Amazon Bedrock, Google Cloud Vertex AI, Microsoft Foundry, or an LLM gateway, without individual Claude accounts.

> [!WARNING]
>
> After the September and October 2026 Microsoft 365 updates on Windows, some
> users are missing their chat history and uploaded skills in the Claude add-in.
> Anthropic is working with Microsoft to solve this issue. In the meantime, see
> [what you and your IT team can do](/docs/office-agents/data-storage#chat-history-and-skills-missing-after-a-microsoft-365-update-on-windows).

Organizations using Amazon Bedrock, Google Cloud Vertex AI,
Microsoft Foundry, or an LLM gateway can deploy Claude's Office add-ins without
requiring individual Claude accounts. The add-in connects through your
organization's infrastructure, sends prompts to the provider your
organization chooses, and receives Claude's responses from it. See
[What Anthropic collects](#what-anthropic-collects) for what reaches
Anthropic on Amazon Bedrock, Google Cloud Vertex AI, and
Microsoft Foundry.

Azure AI Foundry is the former name of Microsoft Foundry.

## Connection paths

Four connection paths are available. Your IT admin selects one during
deployment. End users see the same interface regardless.

| Path | How it works |
| - | - |
| LLM gateway | Requests route through your gateway (LiteLLM, Portkey, Kong, and others) to your chosen provider. Matches the pattern used by Claude Code. |
| Bedrock direct | The add-in authenticates through Microsoft Entra ID and calls Amazon Bedrock directly. |
| Vertex AI direct | The add-in authenticates through Google OAuth and calls Vertex AI directly. |
| Foundry direct | The add-in calls your Microsoft Foundry resource directly, authenticating with each user's Microsoft Entra ID token (keyless) or with the resource API key. |

## Requirements by connection path

All paths need:

* Claude for Excel, PowerPoint, Word, or Outlook installed from
  Microsoft AppSource or via admin deployment.
* Microsoft 365 with Entra ID for admin consent and token issuance.
* For Outlook: Microsoft Graph admin consent for `Mail.ReadWrite`,
  `Calendars.Read`, `User.Read`, and `offline_access`, granted via
  Anthropic's app or your own Entra app registration.
* For Outlook: Claude Opus 4.7 or later, or Claude Sonnet 5 or later,
  available on your connection path.

| Path | Additional requirements |
| - | - |
| LLM gateway | Gateway URL and API token from your IT team. |
| Bedrock direct | AWS account with Claude model access enabled in the target region. IAM OIDC identity provider and role configured to trust Microsoft Entra ID tokens. |
| Vertex AI direct | Google Cloud project with Vertex AI API enabled and Claude model access. Google OAuth client configured with the add-in's redirect URI. |
| Foundry direct | Microsoft Foundry resource with at least one Claude model deployed. Deployment names must use default model IDs (for example, `claude-opus-4-8`), not custom names. You also need one of two credential paths. **Keyless**: your own Entra app registration with the Azure Cognitive Services `user_impersonation` delegated permission (admin-consented), and users holding the Cognitive Services User role on the resource (see [Foundry direct without an API key](#foundry-direct-without-an-api-key)). **API key**: the resource API key, found in Azure Portal under your Foundry resource, Keys and Endpoint, KEY 1. |

Your organization's IT team manages these resources. Anthropic cannot
provide or reset credentials.

> [!NOTE]
>
> Bedrock direct does not support AWS GovCloud (US) regions. An alternative
> is an [LLM gateway](#gateway-requirements-for-it-teams) that your
> organization operates. Anthropic has not tested a gateway with Amazon
> Bedrock in GovCloud.

## Network allowlist

The add-in requires access to specific domains. The list depends on
whether your organization uses the Anthropic API directly (first party,
or 1P) or a third-party platform (3P).

> [!NOTE]
>
> In all configurations, prompts and responses travel only to your chosen
> inference provider. Domains pointing to Anthropic (such as
> `pivot.claude.ai`) serve the add-in's interface, feature configuration,
> and operational telemetry, not prompt or response content.
>
> [Dictation](/docs/office-agents/dictation) is an exception. It is available
> only when users sign in with a Claude account and inference goes to
> `api.anthropic.com`. The add-in sends the user's Claude access token and
> streams the user's audio over a WebSocket connection to `pivot.claude.ai`,
> which forwards them to Anthropic's transcription service and returns the
> transcribed text.
>
> Icon search in PowerPoint is another exception. Like dictation, it is
> available only when users sign in with a Claude account and inference goes
> to `api.anthropic.com`. When Claude searches Microsoft's icon library, the
> add-in sends the search words that Claude writes to `pivot.claude.ai`,
> which passes them to Microsoft's icon service. The words can reflect the
> conversation or the presentation. The request to Microsoft does not include
> the user's account or email address.

### Anthropic API (1P)

Use this table if your organization signs in with Claude accounts and
inference goes to `api.anthropic.com`.

| Domain | Required when | Purpose |
| - | - | - |
| `pivot.claude.ai` | Always | Add-in host serving task pane UI, analytics, icon search through Microsoft's icon service, skill downloads, telemetry, and the WebSocket relay for dictation audio. |
| `claude.ai` | Always | Anthropic OAuth sign-in and feature-flag evaluation. |
| `hcaptcha.com`, `*.hcaptcha.com` | Always | hCaptcha browser check on the `claude.ai` sign-in and approval pages, which open in the user's web browser. If these domains are blocked, the sign-in approval can fail with a message that the browser couldn't be verified. |
| `assets-proxy.anthropic.com` | Always | Scripts and stylesheets for the `claude.ai` sign-in and approval pages, which open in the user's web browser. If this domain is blocked, the approval page can't finish loading, and the sign-in can't be approved. |
| `api.anthropic.com` | Always | Claude inference API, file uploads, code-execution containers, each user's list of MCP connectors, and [diagnostic traces](/docs/office-agents/data-storage#what-leaves-the-device). |
| `appsforoffice.microsoft.com` | Always | Microsoft Office.js runtime script (required by all Office add-ins). |
| `ajax.aspnetcdn.com` | Always | Microsoft Ajax JavaScript Library, which Office and Office add-ins use. Microsoft lists this domain as required for Microsoft 365. |
| `login.microsoftonline.com` | If using Outlook | Microsoft Entra ID sign-in via Nested App Auth for the Graph token. |
| `o1158394.ingest.us.sentry.io` | Optional | Crash and error reporting; blocking degrades diagnostics only. |
| `mcp-proxy.anthropic.com` | If using MCP connectors | Proxy for MCP connector tool calls. |
| `bridge.claudeusercontent.com` | If using work across apps | WebSocket bridge for the work-across-apps feature. |
| `graph.microsoft.com` | If using Outlook | Microsoft Graph mailbox and calendar API. |

If your organization has
[IP allowlisting](https://support.claude.com/en/articles/13200993-restrict-access-to-claude-with-ip-allowlisting)
enabled for Claude, route `bridge.claudeusercontent.com` through the same
proxy egress as `claude.ai` and `api.anthropic.com`, for example by
placing it in the same Zscaler app segment or Netskope steering policy. If
you cannot route it that way, add the egress address your proxy uses for
that domain to your organization's Claude IP allowlist, but only when that
address is dedicated to your organization: a shared proxy egress range also
admits the proxy vendor's other customers.

Anthropic checks connections to `bridge.claudeusercontent.com` against your
organization's Claude IP allowlist using the address they arrive from. If
your proxy sends traffic for that domain out through an address that is not
on that allowlist,
[work across apps](/docs/office-agents/work-across-apps) stops while the rest of
the add-in keeps working.
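
You can check for this mismatch before rollout. The sketch compares the
egress address your proxy uses for each domain with your allowlist. It
assumes the allowlist is written as CIDR ranges; the function name and all
addresses are hypothetical.

```python
from ipaddress import ip_address, ip_network


def unlisted_domains(egress: dict[str, str], allowlist: list[str]) -> list[str]:
    """Return the domains whose egress address is outside every allowed range."""
    networks = [ip_network(cidr) for cidr in allowlist]
    return sorted(
        domain
        for domain, address in egress.items()
        if not any(ip_address(address) in network for network in networks)
    )


# Hypothetical values from the documentation-only IP ranges.
allowlist = ["203.0.113.0/28"]  # Assumption: the allowlist is in CIDR form.
egress = {
    "claude.ai": "203.0.113.5",
    "api.anthropic.com": "203.0.113.5",
    "bridge.claudeusercontent.com": "198.51.100.20",
}
print(unlisted_domains(egress, allowlist))  # ['bridge.claudeusercontent.com']
```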

### Third-party platforms (3P)

Use this table if your organization signs in with Microsoft Entra ID
and inference goes to your LLM gateway, Bedrock, Vertex AI, or
Microsoft Foundry.

| Domain | Required when | Purpose |
| - | - | - |
| `pivot.claude.ai` | Always | Add-in host serving task pane UI, analytics, and telemetry. |
| `claude.ai/api/` | Always | Feature-flag evaluation without sign-in. |
| `appsforoffice.microsoft.com` | Always | Microsoft Office.js runtime script. |
| `ajax.aspnetcdn.com` | Always | Microsoft Ajax JavaScript Library, which Office and Office add-ins use. Microsoft lists this domain as required for Microsoft 365. |
| `login.microsoftonline.com` | Always | Microsoft Entra ID sign-in via Nested App Auth; reads admin config and issues tokens. |
| `o1158394.ingest.us.sentry.io` | Optional | Crash and error reporting; blocking degrades diagnostics only. |
| Your LLM gateway URL | If using LLM gateway | Your organization's LLM gateway for inference. |
| `sts.amazonaws.com` | If using Bedrock direct | AWS STS, which exchanges the Entra ID token for temporary Bedrock credentials. |
| `bedrock-runtime.<region>.amazonaws.com` | If using Bedrock direct | Bedrock inference endpoint; replace `<region>` with your configured AWS region. |
| `accounts.google.com` | If using Vertex AI direct | Google OAuth consent screen. |
| `oauth2.googleapis.com` | If using Vertex AI direct | Google OAuth token exchange and refresh. |
| `aiplatform.googleapis.com` | If using Vertex AI direct | Vertex AI global inference endpoint. |
| `<region>-aiplatform.googleapis.com` | If using Vertex AI direct | Vertex AI regional inference endpoint; replace `<region>` with your GCP region. |
| `aiplatform.us.rep.googleapis.com`, `aiplatform.eu.rep.googleapis.com` | If using Vertex AI direct with region `us` or `eu` | Vertex AI multi-region inference endpoints. |
| `<resource>.services.ai.azure.com` | If using Foundry direct | Microsoft Foundry inference endpoint; replace `<resource>` with your resource name. |
| Your Vertex AI gateway URL | If using Vertex AI direct through your own gateway | The gateway or proxy set in `gcp_base_url`. Connections made while it is set do not call `aiplatform.googleapis.com` or `<region>-aiplatform.googleapis.com`. Google sign-in still uses `accounts.google.com` and `oauth2.googleapis.com`. |
| Your Foundry gateway URL | If using Foundry direct through your own gateway | The gateway or proxy set in `azure_base_url`. Connections made while it is set do not call `<resource>.services.ai.azure.com`. |
| Your MCP server URLs | If using connectors | The remote MCP servers listed in `mcp_servers`. The task pane calls them directly from the user's machine, so each must allow CORS for `https://pivot.claude.ai`. For servers that use OAuth sign-in, the same applies to their authorization server. See [Connector requirements for IT teams](#connector-requirements-for-it-teams). |
| `graph.microsoft.com` | If using Outlook | Microsoft Graph mailbox and calendar API. |
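
The table can be read as a small set of rules that yields the list for one
deployment. This is a minimal sketch with hypothetical function and path
names. It assumes that the `us` and `eu` regions use the multi-region host
in place of a regional one and that a `global` region needs no regional
host. It leaves out MCP servers and the optional Sentry domain.

```python
ALWAYS = [
    "pivot.claude.ai",
    "claude.ai/api/",
    "appsforoffice.microsoft.com",
    "ajax.aspnetcdn.com",
    "login.microsoftonline.com",
]


def inference_hosts(path: str, region: str, resource: str, gateway: str) -> list[str]:
    """Return the path-specific entries. The path names are hypothetical."""
    if path == "gateway":
        return [gateway]
    if path == "bedrock":
        return ["sts.amazonaws.com", f"bedrock-runtime.{region}.amazonaws.com"]
    if path == "foundry":
        # A gateway in azure_base_url replaces the resource endpoint.
        return [gateway or f"{resource}.services.ai.azure.com"]
    if path == "vertex":
        hosts = ["accounts.google.com", "oauth2.googleapis.com"]
        if gateway:
            # A gateway in gcp_base_url replaces the aiplatform endpoints.
            return hosts + [gateway]
        hosts.append("aiplatform.googleapis.com")
        if region in ("us", "eu"):  # Assumption: replaces the regional host.
            hosts.append(f"aiplatform.{region}.rep.googleapis.com")
        elif region != "global":  # Assumption: global has no regional host.
            hosts.append(f"{region}-aiplatform.googleapis.com")
        return hosts
    raise ValueError(f"unknown connection path: {path}")


def required_entries(path, region="", resource="", gateway="", outlook=False):
    """Combine the always-required, path-specific, and Outlook entries."""
    entries = ALWAYS + inference_hosts(path, region, resource, gateway)
    return entries + ["graph.microsoft.com"] if outlook else entries


print("\n".join(required_entries("bedrock", region="us-east-1", outlook=True)))
```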

## Deploy the add-in for your organization

Use the `claude-for-msft-365-install` plugin to configure and deploy the add-in
across your organization. The plugin provisions cloud resources (for
Bedrock or Vertex AI direct), generates the add-in manifest, and obtains
admin consent in a single guided flow.

### Run the setup wizard

[Install the plugin](https://github.com/anthropics/financial-services/tree/main/claude-for-msft-365-install)
from the financial services marketplace, then run the setup wizard
from inside Claude.

Add the marketplace in your shell:

```bash theme={null}
claude plugin marketplace add anthropics/financial-services
```

Install the plugin:

```bash theme={null}
claude plugin install claude-for-msft-365-install@claude-for-financial-services
```

Keep the plugin current before each deployment. List installed plugins
with `claude plugin list` and compare your version against the
[latest published version](https://github.com/anthropics/financial-services/blob/main/claude-for-msft-365-install/.claude-plugin/plugin.json).
If yours is older, update it:

```bash theme={null}
claude plugin update claude-for-msft-365-install@claude-for-financial-services
```

Then, from inside Claude, run the setup wizard:

```
/claude-for-msft-365-install:setup
```

The wizard walks you through the path you chose:

* **LLM gateway**: collects the gateway URL and token, determines the
  API format, generates the manifest, and handles Azure admin consent.
* **Bedrock direct**: creates the IAM OIDC identity provider and role,
  generates the manifest, and handles Azure admin consent.
* **Vertex AI direct**: walks through Google OAuth client creation,
  generates the manifest, and handles Azure admin consent.
* **Foundry direct**: captures `azure_resource_name` and
  `azure_api_key`, then generates the manifest. For keyless Entra ID
  sign-in, add the parameters described in
  [Foundry direct without an API key](#foundry-direct-without-an-api-key)
  to the generated manifest.

When the wizard finishes, the add-in is ready for tenant-wide deployment.

> [!NOTE]
>
> The Bedrock and Vertex AI paths require Node.js for manifest generation
> and validation. The wizard checks for it and prompts you to install it if
> it is missing.

### Available commands

The plugin exposes the following slash commands once installed.

| Command | Function |
| - | - |
| `/claude-for-msft-365-install:setup` | Interactive wizard: provisions cloud resources, handles admin consent, and writes the manifest. |
| `/claude-for-msft-365-install:manifest` | Generates a customized add-in manifest XML. |
| `/claude-for-msft-365-install:consent` | Generates the Azure admin-consent URL for the add-in's app registration. |
| `/claude-for-msft-365-install:update-user-attrs` | Writes per-user connection values via Microsoft Graph extension attributes. |
| `/claude-for-msft-365-install:bootstrap` | Builds a bootstrap endpoint for per-user MCP servers, skills, and dynamic config. |
| `/claude-for-msft-365-install:debug` | Diagnoses deployment issues: stale config after a manifest update, connection failures, an add-in that does not appear, sign-in or admin-consent loops, and reading the add-in's error paste. |
| `/claude-for-msft-365-install:export-data` | Makes a read-only copy of a user's chat history, skills, connector registrations, and settings before a device is rebuilt. See [Data storage and retention](/docs/office-agents/data-storage). |

Run `/claude-for-msft-365-install:debug` whenever a connection or sign-in
does not behave as expected. It triages from the symptom, reads the "Copy
error details" paste from the connection-failed screen, and explains how
each connection path works, so you can resolve most third-party platform
questions without escalating.

### What the wizard provisions

The resources that the setup wizard creates in your cloud account, if any,
depend on the connection path you choose.

| Path | Provisioned resources |
| - | - |
| LLM gateway | None. Collects your gateway URL and token, then generates the manifest. |
| Bedrock direct | An IAM OIDC identity provider trusting Microsoft Entra ID tokens, a role with `bedrock:InvokeModel` and `bedrock:InvokeModelWithResponseStream` permissions, and a trust policy scoped to the Claude add-in's application ID. See [Limit who can assume the Bedrock role](#limit-who-can-assume-the-bedrock-role). |
| Vertex AI direct | Walks through creating a Google OAuth client in the GCP Console (not automatable via CLI), enables the Vertex AI API, and captures the client ID and secret for the manifest. |
| Foundry direct | None. Collects the resource name and API key for the manifest. |

### Limit who can assume the Bedrock role

The Bedrock role's trust policy accepts any ID token that Microsoft Entra ID
issues in your tenant for the add-in's application ID. By default,
Microsoft Entra ID makes an application
[available to all users of the tenant](https://learn.microsoft.com/en-us/entra/identity-platform/howto-restrict-your-app-to-a-set-of-users).
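
A trust policy of this kind might look like the output of the following
sketch. It follows the standard AWS web identity shape and assumes the
Microsoft Entra ID v2.0 issuer, `login.microsoftonline.com/<tenant>/v2.0`.
The account ID, tenant ID, and function name are placeholders, and the
policy that the wizard writes may differ.

```python
import json


def trust_policy(account_id: str, tenant_id: str, app_ids: list[str]) -> dict:
    """Build a trust policy that accepts the tenant's tokens for app_ids."""
    # Assumption: the identity provider uses the v2.0 issuer.
    provider = f"login.microsoftonline.com/{tenant_id}/v2.0"
    return {
        "Version": "2012-10-17",
        "Statement": [
            {
                "Effect": "Allow",
                "Principal": {
                    "Federated": f"arn:aws:iam::{account_id}:oidc-provider/{provider}"
                },
                "Action": "sts:AssumeRoleWithWebIdentity",
                # The only condition is the audience; no user or group is named.
                "Condition": {"StringEquals": {f"{provider}:aud": app_ids}},
            }
        ],
    }


policy = trust_policy(
    "111122223333",  # Placeholder AWS account ID.
    "00000000-0000-0000-0000-000000000000",  # Placeholder tenant ID.
    ["c2995f31-11e7-4882-b7a7-ef9def0a0266"],  # Anthropic's application ID.
)
print(json.dumps(policy, indent=2))
```

The principal pins the tenant and the condition pins the application, so
nothing in such a policy tells one user of the tenant from another.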

The users and groups you choose in
[Deploy to Microsoft 365](#deploy-to-microsoft-365) decide who receives your
manifest. They do not decide who can assume the role. According to Microsoft's
and AWS's documentation, any user in the tenant who has the role ARN, which is not a
secret, can invoke Claude models at your AWS account's expense.

The role that the wizard creates grants only the two Bedrock invoke
permissions, so the exposure is model spend, not access to your data.

For an OIDC identity provider, AWS has
[no condition key for group membership](https://docs.aws.amazon.com/IAM/latest/UserGuide/reference_policies_iam-condition-keys.html#condition-keys-wif).
Narrow access in Microsoft Entra ID instead: require assignment on the
enterprise application whose ID the trust policy names. Microsoft Entra ID
then issues tokens for that application only to the users you assign.

Requiring assignment covers every sign-in through the application, not only
Bedrock. With
[Anthropic's Microsoft Entra application](#identify-anthropic%E2%80%99s-microsoft-entra-application),
that includes [per-user configuration](#per-user-configuration), a bootstrap
endpoint, and Claude for Outlook's mailbox features. In Outlook, a user who is
not assigned sees
["Your admin needs to grant you access"](/docs/office-agents/outlook#mailbox-features-are-unavailable).
Assign all of those users before you turn the setting on.

**1. Open the enterprise application**

In the Microsoft Entra admin center, go to Enterprise applications and
search for the application ID in the role's trust policy. For Anthropic's
application, that is `c2995f31-11e7-4882-b7a7-ef9def0a0266`. The
application is listed only after consent.

**2. Confirm admin consent**

Under Permissions, confirm that admin consent is granted for everything
your users need, including
[Microsoft Graph consent](/docs/office-agents/outlook#grant-microsoft-graph-consent)
for Outlook. Once an application requires assignment, Microsoft Entra ID
no longer lets users consent for themselves.

**3. Assign your users**

Under Users and groups, add everyone who uses the add-in. Assigning a
group requires Microsoft Entra ID P1 or P2, and
[members of nested groups are not included](https://learn.microsoft.com/en-us/entra/identity/enterprise-apps/assign-user-or-group-access-portal).

**4. Require assignment**

Under Properties, set "Assignment required?" to Yes and save.

Assignment limits who can get a token, not which roles that user can assume.
If you create several roles for different teams, every assigned user passes
the trust policy of each role that names the application.
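
Before you require assignment, it helps to list who would lose access. This
sketch models the rule that members of nested groups are not included. It
assumes you have already exported the assignments and group memberships;
the function, user, and group names are hypothetical.

```python
def locked_out(
    needed: set[str],
    direct_users: set[str],
    assigned_groups: set[str],
    members: dict[str, set[str]],
) -> list[str]:
    """Return the users who need the add-in but would not be assigned."""
    assigned = set(direct_users)
    for group in assigned_groups:
        # A member that is itself a group is skipped, not expanded.
        assigned |= {member for member in members[group] if member not in members}
    return sorted(needed - assigned)


# Hypothetical export: "interns" is a group nested inside "finance".
members = {"finance": {"ana", "interns"}, "interns": {"raj"}}
needed = {"ana", "lee", "raj"}
print(locked_out(needed, {"lee"}, {"finance"}, members))  # ['raj']
```

In this example, assigning `interns` directly empties the list.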

#### Limit the role with your own Entra application

If some users of Anthropic's application should not have the role, move
Bedrock to an application that you own. The role is limited only when every
application ID in its trust policy requires assignment, so do not skip the
last step, which removes Anthropic's application ID.

**1. Register the application**

Follow the first three steps of
[Use your own Entra app instead](/docs/office-agents/outlook#use-your-own-entra-app-instead).
The mail and calendar permissions are for Outlook only. Every Office app
needs `User.Read` with admin consent. For Excel, PowerPoint, and Word on
the web, also add the single-page application redirect URI
`https://pivot.claude.ai/msal-redirect.html`.

**2. Add the application in AWS**

Add its application ID to the identity provider's client ID list and to
the trust policy, beside Anthropic's.

**3. Assign users and require assignment**

In Enterprise applications, open your application. Under Users and groups,
add everyone who should have the role. Then, under Properties, set
"Assignment required?" to Yes.
[Limit who can assume the Bedrock role](#limit-who-can-assume-the-bedrock-role)
has each step in full.

**4. Regenerate every manifest that uses Bedrock**

Run the [setup wizard](#run-the-setup-wizard) with `graph_client_id` set
to your application ID for each manifest, including the Outlook manifest.
Raise the number in each `<Version>` element and redeploy.

**5. Remove Anthropic's application ID**

After the new manifests reach your users, remove Anthropic's application
ID from the client ID list and from the trust policy.

If a user's connection still renews through Anthropic's application, the
add-in logs that user out at the next renewal. That user then signs in
again through your application. See
[Change or update your gateway connection](#change-or-update-your-gateway-connection)
for what a log-out deletes.
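
To confirm the result, you can list the application IDs in the trust policy
that do not require assignment. The sketch assumes the IDs appear in
`StringEquals` conditions on keys that end in `:aud`, and that you supply
each application's "Assignment required?" setting yourself. It does not
inspect the identity provider's client ID list. The function name, the
condition key, and your application ID are placeholders.

```python
ANTHROPIC_APP = "c2995f31-11e7-4882-b7a7-ef9def0a0266"
OWN_APP = "11111111-1111-1111-1111-111111111111"  # Placeholder.


def open_app_ids(policy: dict, requires_assignment: dict[str, bool]) -> list[str]:
    """Return trusted application IDs that are open to the whole tenant."""
    trusted = set()
    for statement in policy["Statement"]:
        # Assumption: audiences are matched with StringEquals.
        conditions = statement.get("Condition", {}).get("StringEquals", {})
        for key, value in conditions.items():
            if key.endswith(":aud"):
                # IAM accepts either one string or a list of strings.
                trusted.update([value] if isinstance(value, str) else value)
    # An application with no known setting is treated as open.
    return sorted(app for app in trusted if not requires_assignment.get(app, False))


def policy_for(app_ids: list[str]) -> dict:
    """Build a cut-down policy that holds only the audience condition."""
    return {"Statement": [{"Condition": {"StringEquals": {"issuer:aud": app_ids}}}]}


settings = {ANTHROPIC_APP: False, OWN_APP: True}
print(open_app_ids(policy_for([ANTHROPIC_APP, OWN_APP]), settings))  # After step 3.
print(open_app_ids(policy_for([OWN_APP]), settings))  # After step 5: []
```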

On a manifest with `graph_client_id`, every Microsoft Entra sign-in moves to
your application:

* **Extension attributes**: the ones written for Anthropic's application no
  longer reach the add-in. Configure them on your application, as
  [Per-user configuration](#per-user-configuration) describes.
* **Bootstrap endpoint**: the token's audience becomes your application ID,
  or the API that `entra_scope` names if you set it.

### Per-user configuration

If gateway, Bedrock, or Vertex AI connection values vary per user, such
as different gateway URLs, regions, or AWS roles for different teams, run
`/claude-for-msft-365-install:update-user-attrs` after initial setup to
write them as Microsoft Graph extension attributes. Set `entra_sso=1` in
the manifest so that the add-in reads them at sign-in, where they arrive
as claims in the user's ID token.

By default, the add-in signs in through
[Anthropic's Microsoft Entra application](#identify-anthropic%E2%80%99s-microsoft-entra-application),
which passes only these eight keys to the add-in:

* **LLM gateway**: `gateway_url` and `gateway_token`
* **Bedrock direct**: `aws_role_arn` and `aws_region`
* **Vertex AI direct**: `gcp_project_id`, `gcp_region`,
  `google_client_id`, and `google_client_secret`

Two of the eight, `gateway_token` and `google_client_secret`, are
credentials. Read
[Keep credentials out of extension attributes](#keep-credentials-out-of-extension-attributes)
before you write either one.

Deliver every other key, such as the Foundry direct keys or
`disabled_features`, through the manifest. To vary one per user, return
it from a bootstrap endpoint instead.

If the add-in uses
[your own Entra app registration](/docs/office-agents/outlook#use-your-own-entra-app-instead)
through `graph_client_id`, you choose which keys it receives, and
`entra_sso=1` is still required. Configure each key on that application
as a directory extension attribute with an optional ID token claim, which
reaches the add-in as `extn.<key>`, such as `extn.otlp_endpoint`. An
attribute value holds at most 256 characters, so deliver a longer value,
such as most `access_policies` values, through the manifest or a
bootstrap endpoint.

With either application, neither a claim nor a bootstrap response can set
`entra_sso`, `graph_client_id`, `graph_cloud`, `entra_scope`, or
`gateway_auth_source`, so keep them in the manifest. With Anthropic's
application, `bootstrap_url` stays in the manifest too.
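
These rules can be combined into one decision: given a key that you want to
vary per user, where can you deliver it? The following sketch is one reading
of this section, with a hypothetical function name. It routes credentials to
a bootstrap endpoint and assumes that any `otlp_headers` value holds a token.

```python
MANIFEST_ONLY = {
    "entra_sso", "graph_client_id", "graph_cloud", "entra_scope", "gateway_auth_source",
}
ANTHROPIC_APP_KEYS = {
    "gateway_url", "gateway_token", "aws_role_arn", "aws_region",
    "gcp_project_id", "gcp_region", "google_client_id", "google_client_secret",
}
# Assumption: otlp_headers is always treated as a credential.
CREDENTIALS = {"gateway_token", "google_client_secret", "azure_api_key", "otlp_headers"}
MAX_ATTRIBUTE_LENGTH = 256


def per_user_channel(key: str, value: str, own_app: bool) -> str:
    """Return "attribute", "bootstrap", or "manifest" (cannot vary per user)."""
    fits = len(value) <= MAX_ATTRIBUTE_LENGTH
    if key in MANIFEST_ONLY:
        return "manifest"
    if key == "bootstrap_url":
        # Only your own application can deliver this key as a claim.
        return "attribute" if own_app and fits else "manifest"
    if key in CREDENTIALS or not fits:
        return "bootstrap"
    if own_app or key in ANTHROPIC_APP_KEYS:
        return "attribute"
    return "bootstrap"


print(per_user_channel("aws_region", "us-east-1", own_app=False))  # attribute
print(per_user_channel("disabled_features", "thumbs", own_app=False))  # bootstrap
```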

At load, the add-in resolves configuration from three sources in order of
precedence: a bootstrap endpoint, Microsoft Entra ID extension
attributes, then manifest parameters. Per-user values override the
manifest defaults, so one deployed manifest can serve teams with
different settings.

![The add-in resolves configuration from a bootstrap endpoint, then Entra ID extension attributes, then manifest parameters.](https://mintcdn.com/claude-ai/ipa6YoLZhjD3jbxx/images/office-agents/architecture/config-discovery.png?fit=max\&auto=format\&n=ipa6YoLZhjD3jbxx\&q=85\&s=aad22fe0515b2a378d20474b03084b60)

Configuration resolution at add-in load: bootstrap, Entra ID attributes, then manifest parameters. With Anthropic's Microsoft Entra application, Entra ID attributes carry only eight connection keys, not every configuration key.
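
The precedence order amounts to layering three sets of keys, lowest first.
This sketch illustrates that order and is not the add-in's code. Claims use
the `extn.<key>` form with either application; the function name and sample
values are hypothetical.

```python
MANIFEST_ONLY = {
    "entra_sso", "graph_client_id", "graph_cloud", "entra_scope", "gateway_auth_source",
}
ANTHROPIC_APP_KEYS = {
    "gateway_url", "gateway_token", "aws_role_arn", "aws_region",
    "gcp_project_id", "gcp_region", "google_client_id", "google_client_secret",
}


def resolve(manifest: dict, claims: dict, bootstrap: dict) -> dict:
    """Merge the sources: bootstrap over attributes over manifest."""
    own_app = "graph_client_id" in manifest
    locked = MANIFEST_ONLY if own_app else MANIFEST_ONLY | {"bootstrap_url"}

    attributes = {}
    if manifest.get("entra_sso") == "1":
        for claim, value in claims.items():
            # Both applications prefix attribute claims with "extn.".
            key = claim.removeprefix("extn.")
            if key != claim and (own_app or key in ANTHROPIC_APP_KEYS):
                attributes[key] = value

    config = dict(manifest)
    for source in (attributes, bootstrap):  # The later source wins.
        config.update({k: v for k, v in source.items() if k not in locked})
    return config


config = resolve(
    manifest={"entra_sso": "1", "aws_region": "us-east-1"},
    claims={"extn.aws_region": "us-west-2", "extn.otlp_endpoint": "https://otel.example.com"},
    bootstrap={"disabled_features": ["thumbs"], "entra_sso": "0"},
)
print(config)
```

Here the claim overrides `aws_region`, `otlp_endpoint` is dropped because it
is not one of the eight keys, and the bootstrap value for `entra_sso` is
ignored.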

### Keep credentials out of extension attributes

Extension attributes are directory data, not a secret store. Microsoft
states that
[anyone with permissions to read the object can read the extension data](https://learn.microsoft.com/en-us/entra/fundamentals/custom-security-attributes-overview),
and warns against using extensions to store
[account credentials](https://learn.microsoft.com/en-us/graph/extensibility-overview).

By default, member users of a Microsoft Entra tenant can
[read all directory information, with a few exceptions](https://learn.microsoft.com/en-us/entra/fundamentals/users-default-permissions).
A credential that you store on one user is therefore likely readable by that
user's colleagues, and by any application with permission to read the user's
full profile. Whoever reads a gateway token can use your gateway as that user.

Use attributes for values that are not secret, such as URLs, regions, project
IDs, and role ARNs. This applies to your own Entra app registration too: leave
out any key whose value holds a credential, such as `azure_api_key` or an
`otlp_headers` value with a token.

To give each user or team their own credential, choose one of these:

* **Bootstrap endpoint**: set `bootstrap_url` and `entra_sso=1` in the
  manifest, and return `gateway_token`, `google_client_secret`, or another
  credential in the response. Your endpoint validates the Microsoft Entra
  token's signature, issuer, and audience before it answers, so each user
  receives only their own values. This works with Anthropic's
  Microsoft Entra application. Run `/claude-for-msft-365-install:bootstrap`
  to build one.
* **Microsoft Entra token as the gateway credential**: the add-in sends the
  user's own Microsoft Entra access token to your gateway, so there is no
  separate gateway token to store. Run
  `/claude-for-msft-365-install:manifest` for the steps. This option requires:
  * a gateway that validates Microsoft Entra tokens
  * your own Entra app registration
  * the manifest keys `gateway_auth_source=entra`, `entra_sso=1`,
    `graph_client_id`, and `entra_scope`
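
For the bootstrap option, the core of the endpoint is to validate the token
and only then look up the caller's values. A minimal sketch using the PyJWT
library follows. It assumes a bearer token in the `Authorization` header,
the v2.0 issuer format, lookup by the `oid` claim, and a flat JSON response.
The function names are hypothetical, and the endpoint that the plugin builds
may differ.

```python
from typing import Callable


def entra_decoder(tenant_id: str, audience: str) -> Callable[[str], dict]:
    """Return a function that checks signature, issuer, audience, and expiry."""
    import jwt  # PyJWT with its crypto extra; needed only for real tokens.

    authority = f"https://login.microsoftonline.com/{tenant_id}"
    keys = jwt.PyJWKClient(f"{authority}/discovery/v2.0/keys")

    def decode(token: str) -> dict:
        try:
            key = keys.get_signing_key_from_jwt(token).key
            return jwt.decode(
                token,
                key,
                algorithms=["RS256"],
                audience=audience,
                issuer=f"{authority}/v2.0",  # Assumption: v2.0 tokens.
            )
        except jwt.PyJWTError as error:
            raise PermissionError("invalid token") from error

    return decode


def bootstrap_response(
    authorization: str, decode: Callable[[str], dict], secrets: dict[str, str]
) -> tuple[int, dict]:
    """Return an HTTP status and a body that holds only the caller's token."""
    # Assumption: the token arrives as "Authorization: Bearer <token>".
    scheme, _, token = authorization.partition(" ")
    if scheme.lower() != "bearer" or not token:
        return 401, {}
    try:
        claims = decode(token)
    except PermissionError:
        return 401, {}
    # Assumption: secrets are keyed by oid, the user's object ID in the tenant.
    secret = secrets.get(claims.get("oid", ""))
    if secret is None:
        return 403, {}
    return 200, {"gateway_token": secret}
```

Passing the decoder in as an argument keeps the lookup logic testable
without network access.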

If an attribute already holds a credential, retire it in this order.

**1. Move to one of the two options**

Set up the bootstrap endpoint or the Microsoft Entra token, and confirm
that users connect through it.

**2. Clear the attribute**

Write a JSON `null` to it.

**3. Replace the credential where it was issued**

A copy that someone read from the attribute then no longer works. A
bootstrap endpoint passes a new `gateway_token` to connected users.

A bootstrap endpoint does not update a Vertex AI connection. Keep the old
`google_client_secret` enabled and return the new one from the endpoint.
Then ask Vertex AI users to
[log out and sign in again](#change-or-update-your-gateway-connection).
Logging out deletes saved Claude for Outlook conversations and writing
style, so warn users first. Then disable the old secret. When Google
refuses the old secret, the add-in logs out any user who still holds it.
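
For step 2, the request to Microsoft Graph could be built as in this sketch.
Directory extension attributes are named
`extension_<application ID without hyphens>_<name>`. The sketch assumes that
the attribute is registered on Anthropic's application under the key's own
name and that your tenant uses the global Graph endpoint; the function name,
user, and access token are placeholders.

```python
import json
from urllib.parse import quote
from urllib.request import Request


def clear_attribute_request(user: str, app_id: str, key: str, token: str) -> Request:
    """Build, but do not send, a PATCH that sets the attribute to JSON null."""
    # Assumption: the attribute is registered on app_id with the name key.
    attribute = f"extension_{app_id.replace('-', '')}_{key}"
    return Request(
        f"https://graph.microsoft.com/v1.0/users/{quote(user)}",
        data=json.dumps({attribute: None}).encode(),  # None becomes null.
        headers={"Authorization": f"Bearer {token}", "Content-Type": "application/json"},
        method="PATCH",
    )


request = clear_attribute_request(
    "ana@example.com",  # Placeholder user.
    "c2995f31-11e7-4882-b7a7-ef9def0a0266",
    "gateway_token",
    "placeholder-access-token",
)
print(request.data.decode())
# {"extension_c2995f3111e74882b7a7ef9def0a0266_gateway_token": null}
```

To send it, pass the request to `urllib.request.urlopen` with a token that
is allowed to update the user.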

### Keep credentials out of the manifest URL query string

Prefer a bootstrap endpoint (`bootstrap_url`) or Entra ID sign-in with
`gateway_auth_source=entra`, so no credential appears in the manifest or
in any URL. If you keep URL configuration, put `gateway_token`,
`azure_api_key`, `google_client_secret`, `otlp_headers`,
`inference_headers`, and `mcp_servers` after `#`, never after `?`:
the browser sends the query string to the server on every load, where
request logs record it, while the fragment stays in the browser. The
add-in warns in the console when one of these keys arrives in the query
string and, starting October 19, 2026, ignores it there.

The following example shows the change. Apply it to both `SourceLocation`
and the `Taskpane.Url` resource, and keep `&` written as `&amp;` in the XML.

```text theme={null}
before: https://pivot.claude.ai/?gateway_url=https://ai-gateway.example.com/v1&amp;gateway_token=sk-gw-xxxxx&amp;m=excel3p-1.0.0.1
after:  https://pivot.claude.ai/?gateway_url=https://ai-gateway.example.com/v1&amp;m=excel3p-1.0.0.1#gateway_token=sk-gw-xxxxx
```
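
If you maintain several manifests, you can script this change. The sketch
works on the URL exactly as it appears in the XML, so it leaves values
untouched. It handles a URL with one sensitive key and expects that the URL
has no numeric character references; the function name is hypothetical.

```python
SENSITIVE_KEYS = {
    "gateway_token", "azure_api_key", "google_client_secret",
    "otlp_headers", "inference_headers", "mcp_servers",
}
SEPARATOR = "&amp;"  # "&" as written in the manifest XML.


def move_to_fragment(url: str) -> str:
    """Move one sensitive key=value pair from the query string to the fragment."""
    base, _, fragment = url.partition("#")
    path, _, query = base.partition("?")
    kept = []
    moved = [fragment] if fragment else []
    for pair in filter(None, query.split(SEPARATOR)):
        key = pair.split("=", 1)[0]
        (moved if key in SENSITIVE_KEYS else kept).append(pair)
    if len(moved) > 1:
        raise ValueError("More than one fragment value: regenerate the manifest instead.")
    result = path
    if kept:
        result += "?" + SEPARATOR.join(kept)
    if moved:
        result += "#" + moved[0]
    return result


before = (
    "https://pivot.claude.ai/?gateway_url=https://ai-gateway.example.com/v1"
    "&amp;gateway_token=sk-gw-xxxxx&amp;m=excel3p-1.0.0.1"
)
print(move_to_fragment(before))
```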

Before you redeploy the manifest from the Microsoft 365 admin center, raise
the number in its `<Version>` element, for example from `1.0.0.1` to
`1.0.0.2`. Microsoft requires a
[higher version number for every manifest change](https://learn.microsoft.com/en-us/office/dev/add-ins/publish/maintain-breaking-changes),
and without one, Office can keep using the old manifest.
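
A small helper can raise the last part of the version so the step is not
forgotten. This sketch assumes that the manifest has exactly one
`<Version>` element with a dotted numeric value; the function name is
hypothetical.

```python
import re

VERSION = re.compile(r"<Version>(\d+(?:\.\d+)*)</Version>")


def bump_version(manifest_xml: str) -> str:
    """Return the manifest with the last version part increased by one."""

    def bump(match: re.Match) -> str:
        *head, last = match.group(1).split(".")
        return f"<Version>{'.'.join(head + [str(int(last) + 1)])}</Version>"

    updated, count = VERSION.subn(bump, manifest_xml)
    if count != 1:  # Assumption: one <Version> element per manifest.
        raise ValueError(f"expected one <Version> element, found {count}")
    return updated


print(bump_version("<Version>1.0.0.1</Version>"))  # <Version>1.0.0.2</Version>
```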

### Admin feature controls

The `disabled_features` configuration key turns off individual add-in
features for your users. Set it as a comma-separated manifest parameter to
apply one list org-wide, or return it from a bootstrap endpoint as a JSON
array to vary it per user.

| Slug | Effect |
| - | - |
| `skills.authoring` | Blocks creating, editing, and uploading skills. Running admin-provisioned skills is unaffected. |
| `thumbs` | Blocks response feedback (thumbs up / down and the follow-up prompt). |
| `addin.access` | Kill switch: the add-in refuses to run. |
| `file.upload` | Blocks attaching files to the conversation. |
| `web_search` | Removes the built-in web search and web fetch tools, whose queries are served by Anthropic's search provider, along with the user-facing web search toggle. Code execution is unaffected. |
| `code_execution` | Removes server-side code execution, where Claude runs Python in a sandbox outside the user's device. Attached files stay in the add-in, which reads them there. Web search, and the code Claude runs in the add-in to read and edit the open document, are unaffected. |
| `permission_mode.accept_all_edits` | Keeps users in "Ask before edits": "Accept all edits" and "Skip all permissions" can't be turned on, and users already in either mode go back to "Ask before edits". The add-in keeps the mode saved on the device, and that mode applies again wherever this slug does not: for a user or a file that your setting does not cover, or after you remove the slug. Connector "Always allow" choices and Outlook's "Always allow mailbox search" are unaffected. |
| `permission_mode.dangerously_always_allow` | Removes the "Dangerously always allow" button from approval cards. That button switches users to the mode shown as "Skip all permissions"; with this slug set, users already in that mode are moved to "Accept all edits". |
| `mail.delete` | Stops Claude from moving mail to Deleted Items or Junk Email, in every permission mode. In any add-in that has the slug, it also blocks the Microsoft 365 connector's tools that delete mail. Archiving and filing are unaffected. See [Stop Claude from deleting mail](/docs/office-agents/outlook#stop-claude-from-deleting-mail). |
| `auto_open.default_on` | Changes a default and removes no feature. When a user opens Claude in a file, Claude for Excel, PowerPoint, and Word no longer mark that file to reopen Claude automatically. The mark is the `Office.AutoShowTaskpaneWithDocument` setting described under [data storage](/docs/office-agents/data-storage#what-claude-for-m365-stores). Under **Auto-open Claude** in the add-in's settings, a user can turn this back on for their own files with **In files where you've opened Claude**, or for one file with **In this file**. A choice a user has already made with **In files where you've opened Claude** stays in force on their device. Files already marked keep reopening Claude until someone opens the file, turns off **In this file**, and saves it. If a bootstrap endpoint or your own Entra claims also return `disabled_features`, list the slug in every source that does, since each such list replaces the manifest's. You can't set this slug in the [Enterprise Admin Console](/docs/office-agents/admin-console). If you turn off any other feature there, the console's list of turned-off features replaces the manifest's `disabled_features` for members who sign in to your organization, so this slug no longer applies to them. |

Unknown slugs are ignored, so setting a slug from a newer add-in version
on an older deployment is safe.
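
The same rule means that a misspelled slug fails silently, and a bootstrap
list that replaces the manifest's list can drop a slug just as quietly. This
sketch checks for both before deployment. The function names and sample
values are hypothetical, and the set of known slugs is assumed to be the
table on this page.

```python
import json

# Assumption: this set matches the add-in version you deploy.
KNOWN_SLUGS = {
    "skills.authoring", "thumbs", "addin.access", "file.upload", "web_search",
    "code_execution", "permission_mode.accept_all_edits",
    "permission_mode.dangerously_always_allow", "mail.delete", "auto_open.default_on",
}


def parse_manifest_value(value: str) -> set[str]:
    """Split the comma-separated manifest parameter into slugs."""
    return {slug.strip() for slug in value.split(",") if slug.strip()}


def review(manifest_value: str, bootstrap_json: str) -> dict[str, list[str]]:
    """Report unknown slugs and manifest slugs that the bootstrap list omits."""
    manifest = parse_manifest_value(manifest_value)
    bootstrap = set(json.loads(bootstrap_json))
    return {
        "unknown": sorted((manifest | bootstrap) - KNOWN_SLUGS),
        "dropped": sorted(manifest - bootstrap),
    }


report = review("thumbs,auto_open.default_on", '["thumbs", "web_serach"]')
print(report)  # {'unknown': ['web_serach'], 'dropped': ['auto_open.default_on']}
```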

No slug or other configuration key removes the "Always allow" button, such as
"Always allow FactSet tools", from a connector's approval card. To keep a
connector from your users, leave its server out of `mcp_servers`. If you
manage the add-in from the Enterprise Admin Console,
[withhold the server](/docs/office-agents/admin-console#withhold-an-mcp-server)
there instead.

Disabling `web_search` pairs well with the `mcp_servers` key: attach your
own search tool from a server inside your network, and with the built-in
search disabled, the model uses the tool you provide. This keeps search
queries on infrastructure you control.

For document-scoped control, such as disabling a feature only on files
carrying certain sensitivity labels, use the `access_policies` key
instead; a statement without a resource behaves exactly like
`disabled_features`. The setup wizard's
`/claude-for-msft-365-install:manifest` and
`/claude-for-msft-365-install:access-policies` commands document both
keys in full.

In `access_policies` statements, identify sensitivity labels with
`mip_label_guid`, not `mip_label_name`. Office for the web, Office for
Mac, and SharePoint can save only the label's ID in a file, so a `deny`
statement that compares a label's name to a value does not block such a
file.

A label ID matches that one label and not its sublabels, so list the ID of
each sublabel you want to cover.
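
The sketch below models only the comparison, to show why matching on a name
can miss a file and why sublabels need their own IDs. It is not the
`access_policies` statement format. The dictionaries, function names, and
GUIDs are placeholders.

```python
# Placeholder IDs for a label and one of its sublabels.
CONFIDENTIAL = "00000000-0000-0000-0000-000000000001"
CONFIDENTIAL_FINANCE = "00000000-0000-0000-0000-000000000002"


def denied_by_name(label, names):
    """Hypothetical name comparison: misses a file that has no saved name."""
    return label.get("name") in names


def denied_by_guid(label, guids):
    """Hypothetical ID comparison: matches only the IDs that are listed."""
    return label.get("guid") in guids


# A file saved with only the label's ID, and a file with a sublabel.
id_only_file = {"guid": CONFIDENTIAL}
sublabel_file = {"guid": CONFIDENTIAL_FINANCE}

print(denied_by_name(id_only_file, {"Confidential"}))  # False
print(denied_by_guid(id_only_file, {CONFIDENTIAL}))  # True
print(denied_by_guid(sublabel_file, {CONFIDENTIAL}))  # False
print(denied_by_guid(sublabel_file, {CONFIDENTIAL, CONFIDENTIAL_FINANCE}))  # True
```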

### Skill limits for a bootstrap endpoint

A bootstrap endpoint can return a `skills` array of admin-provisioned
skills. The add-in applies these limits to each response.

| Limit | Value |
| - | - |
| Skills kept | The first 200 skill names, in array order. No setting changes this number. Uploaded and built-in skills don't count toward it. |
| Repeated names | One skill for each name: the last entry with that name, in the position of the first. |
| Skill `url` | HTTPS, no redirects, CORS for `https://pivot.claude.ai`, and 15 seconds for each download, including the time that it waits for a connection. The add-in downloads up to 20 files at a time. |
| Bootstrap call | 10 seconds in total to get the user's Microsoft Entra token, when the add-in uses one, and to receive the response. This limit applies to each bootstrap call, except the call made when the add-in sets up a new connection, for example at first use or after a sign-out. |
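
To preview which entries the "Skills kept" and "Repeated names" limits leave
in place, you could model them as follows. This is a sketch of the rules in
the table, not the add-in's code; `kept_skills` and the sample entries are
hypothetical.

```python
SKILL_CAP = 200


def kept_skills(skills, cap=SKILL_CAP):
    """Return (kept entries, number of different names). Hypothetical helper."""
    by_name = {}
    for entry in skills:
        # Reassigning an existing key keeps its original position, so each
        # name ends up with its last entry in the position of its first.
        by_name[entry["name"]] = entry
    return list(by_name.values())[:cap], len(by_name)


# Hypothetical entries: "budget" appears twice.
skills = [
    {"name": "budget", "description": "old"},
    {"name": "memo", "description": "Draft memos"},
    {"name": "budget", "description": "new"},
]
kept, count = kept_skills(skills)
print([(s["name"], s["description"]) for s in kept])
# [('budget', 'new'), ('memo', 'Draft memos')]
```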

If a skill fails to load, the add-in doesn't replace it with a later
skill. To see which skills failed to load, select the + button at the
bottom of the chat pane, and then select Skills. A note at the top of the
list names up to three of those skills and gives the number of any others.
The note leaves out a skill that still has a copy from an earlier load.

If a bootstrap call takes more than 10 seconds when the add-in
loads with an existing connection, the add-in has no admin-provisioned
skills until a later bootstrap call succeeds.

To stay within these limits:

* Put the most important skills first.
* Keep each `description` short. The add-in sends the name and description
  of every skill that it keeps to the model with each request, so long
  descriptions add to the size and cost of every request.
* Give each `url` entry a `sha256`. A pane that holds a copy of the file
  then downloads it again only when its `sha256` changes. Without a
  `sha256`, the pane downloads the file again each time it loads the array,
  which includes each time a user opens a list of skills. See
  [Publish a new or changed skill](#publish-a-new-or-changed-skill).
* Keep skill files small. The add-in holds every skill that it loads in
  memory.
* Serve a long list of skill files over HTTP/2. Over HTTP/1.1, a browser
  opens about six connections to a host, and the other downloads wait for a
  free connection. That wait counts toward the 15 seconds.
* Return a different list for each app. The `X-Claude-User-Agent` header
  on each bootstrap call starts with `claude-word`, `claude-excel`,
  `claude-powerpoint`, or `claude-outlook`.
* Use `url` instead of inline `content` for large skills. Inline content
  is part of the bootstrap response, so it counts toward the 10 seconds.
  The add-in downloads skill URLs after the bootstrap call, and only for
  the skills that it keeps.
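
A minimal sketch of returning a different list for each app, assuming your
endpoint groups its skills by app. Only the header's four prefixes come from
this page. The skill names, the shared list, the fallback for an unknown
value, and the text after the prefix in the sample header are hypothetical.

```python
# Hypothetical catalog, keyed by the X-Claude-User-Agent prefix.
SKILLS_BY_APP = {
    "claude-word": ["style-guide"],
    "claude-excel": ["budget-model"],
    "claude-powerpoint": ["brand-deck"],
    "claude-outlook": ["reply-templates"],
}
SHARED_SKILLS = ["glossary"]  # Hypothetical skills that every app gets.


def skill_names_for(user_agent):
    """Return app-specific skill names first, then the shared ones."""
    for prefix, names in SKILLS_BY_APP.items():
        if user_agent.startswith(prefix):
            return names + SHARED_SKILLS
    # Assumption: an unrecognized caller gets only the shared skills.
    return list(SHARED_SKILLS)


# The "/1.0" suffix is a placeholder; only the prefix is documented.
print(skill_names_for("claude-excel/1.0"))  # ['budget-model', 'glossary']
```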

If a response holds more than 200 different skill names, a note at the top
of the list under Skills tells the user how many skills the organization
has and that Claude can use only 200 of them.

The add-in also sends the warning log record
`Bootstrap skill count exceeds cap — truncating` to your
[OpenTelemetry collector](/docs/office-agents/opentelemetry) at
`{your_url}/v1/logs`. On that record, `count` is the number of different
skill names in the response, and `cap` is the limit, 200. Your collector
might not receive this record for the bootstrap call made when the add-in
sets up a new connection.

### Publish a new or changed skill

The add-in loads the `skills` array when the pane loads and at each
scheduled bootstrap call before the response expires. It also calls the
bootstrap endpoint when a user does any of the following:

* Selects New chat.
* Starts the first message of a chat, by typing it or by selecting a
  suggested prompt.
* Opens a list of skills in any chat: types `/` at the start of a word in the
  chat input, or selects the + button at the bottom of the chat pane and then
  selects Skills.

At New chat and at a first message, that extra call happens at most once every
30 seconds in each open pane, counted from the last time the pane read the
skills. When a user opens a list of skills, the add-in always calls the
endpoint, unless an earlier call is still waiting for its answer or the skills
are still loading. A pane therefore has only one of these calls open at a time,
and it ends a call that has no answer after 10 seconds. Nothing else limits how
many of these calls a pane makes in a minute. If a user types `/` while Claude
is replying, the call happens when the reply ends.
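
When you size the endpoint, it may help to write these rules as one decision.
The sketch below is a reading of the rules on this page, not the add-in's
code. The function, its parameters, and the trigger names are hypothetical,
and it assumes that an open call blocks every trigger.

```python
MIN_INTERVAL_SECONDS = 30


def makes_extra_call(trigger, seconds_since_read, call_open=False, loading=False):
    """Guess whether a pane calls the endpoint (hypothetical model)."""
    if call_open:
        return False  # Assumption: one open call blocks every trigger.
    if trigger == "open_skill_list":
        return not loading  # The 30-second interval doesn't apply here.
    if trigger in ("new_chat", "first_message"):
        return seconds_since_read >= MIN_INTERVAL_SECONDS
    return False


print(makes_extra_call("new_chat", 10))  # False
print(makes_extra_call("open_skill_list", 10))  # True
```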

The add-in retries a call up to three times if the endpoint can't be reached
or answers with a 5xx, 408, 425, or 429 status. Skill file downloads aren't
retried. From the response to one of these extra calls, the add-in uses only
the `skills` array. It doesn't apply a token or any other setting, so keep
tokens from earlier calls valid until they expire.
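
With up to three retries, one call can reach the endpoint as many as four
times. The sketch below counts those requests for a sequence of answers. The
function names are hypothetical, `None` stands for an unreachable endpoint,
and it ignores the 10-second limit, which can end a call sooner.

```python
MAX_RETRIES = 3


def is_retried(status):
    """True for an unreachable endpoint (None), any 5xx, 408, 425, or 429."""
    return status is None or 500 <= status <= 599 or status in (408, 425, 429)


def requests_made(answers):
    """Count requests for a list of answers (hypothetical; ignores timeouts)."""
    count = 0
    for status in answers[: MAX_RETRIES + 1]:
        count += 1
        if not is_retried(status):
            break  # A success or a non-retried error ends the call.
    return count


print(requests_made([503, 429, 200]))  # 3
print(requests_made([403, 200]))  # 1
```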

After that call, the add-in loads the array again if an entry might have
changed.

| Skill entry | Counts as changed when |
| - | - |
| With `sha256` | The `sha256`, `name`, or `description` differs. A different `url` alone doesn't count. |
| Inline `content`, no `sha256` | The `content`, `name`, or `description` differs. |
| `url`, no `sha256` | Always. The add-in can't tell whether the file changed. |

An added, removed, or reordered entry also counts as a change, and so does
an entry that failed to load the last time. For entries past the limit of
200, only a change in their number counts.
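
To predict whether a new array makes panes reload, you could compare it with
the previous one as sketched here. The function names and sample entries are
hypothetical, and the sketch assumes that each name appears only once in each
array.

```python
SKILL_CAP = 200


def entry_changed(old, new):
    """Apply the table's three rows to one entry (hypothetical helper)."""
    if new.get("sha256"):
        keys = ("sha256", "name", "description")
    elif new.get("content"):
        keys = ("content", "name", "description")
    else:
        return True  # `url` with no `sha256` always counts as changed.
    return any(old.get(key) != new.get(key) for key in keys)


def needs_reload(old, new, failed_names=frozenset()):
    """Assumes unique names, so array position identifies an entry."""
    if len(old) != len(new):
        return True  # Added or removed entries, including past the limit.
    # A reordered entry shows up as a different `name` at the same position.
    return any(
        after["name"] in failed_names or entry_changed(before, after)
        for before, after in zip(old[:SKILL_CAP], new[:SKILL_CAP])
    )


before = [{"name": "memo", "sha256": "a" * 64, "url": "https://example.com/1"}]
moved = [{"name": "memo", "sha256": "a" * 64, "url": "https://example.com/2"}]
print(needs_reload(before, moved))  # False: only the `url` differs.
```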

When the add-in loads the array again, it downloads the `url` of each skill
within the limit of 200, except for these entries:

* An entry with inline `content`.
* An entry whose `sha256` is the same as when the pane last loaded that
  skill. The pane keeps its copy.

The add-in applies the same rule at each scheduled bootstrap call. When the
pane loads, it holds no copies, so it downloads the `url` of each skill within
the limit of 200.

To avoid downloads of files that haven't changed, give each `url` entry a
`sha256`: the SHA-256 of the file, as 64 hexadecimal characters. Update the
`sha256` whenever the file changes. The add-in refuses a downloaded file that
doesn't match it.
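
A minimal sketch of building such an entry, assuming your publishing step has
the exact bytes that the `url` serves. The `skill_entry` helper and the sample
name, URL, and contents are hypothetical.

```python
import hashlib
import json


def skill_entry(name, description, url, data):
    """Build a `skills` entry from the served bytes (hypothetical helper)."""
    return {
        "name": name,
        "description": description,
        "url": url,
        # hexdigest() returns the 64 hexadecimal characters.
        "sha256": hashlib.sha256(data).hexdigest(),
    }


# Placeholder values. In practice, read `data` from the file you upload.
data = b"# Memo skill\n"
entry = skill_entry(
    "memo", "Draft memos", "https://skills.example.com/memo/SKILL.md", data
)
print(json.dumps({"skills": [entry]}, indent=2))
```

Computing the hash in the same step that uploads the file helps keep the two
from drifting apart.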

If you change or remove a file and leave its `sha256` as it was, panes that
already hold the skill don't notice. Each keeps the copy that matched the
`sha256`, and sends no warning log record, until the pane loads again.

The load runs in the background and a chat never waits for it:

* A message sent before the load ends goes without the new skill. A message
  sent after the load ends has it.
* The skills of a load become available together, when its last download
  ends.
* If the call fails or takes more than 10 seconds, the add-in keeps the
  skills that it has.
* If a skill fails to load, the pane keeps the copy it already had until a later
  load of that skill succeeds. The copy is held only in memory: if the pane
  reloads while the file still fails, the skill is missing until it loads.
* A list of skills that is open when the load ends shows the new skill.

For each skill that fails to load, the add-in sends the warning log record
`Bootstrap skill failed to load` to your
[OpenTelemetry collector](/docs/office-agents/opentelemetry). The record doesn't
name the skill. Earlier versions of the add-in sent the error's text in the
record's `reason`. The `reason` is now one of these values. In this table, the
file is the downloaded file or the decoded bytes of the entry's `content`.

| `reason` | Meaning |
| - | - |
| `TimeoutError`, `AbortError` | The download took more than 15 seconds. |
| `http_error` | The file's server returned an error status, which `http_status` holds. |
| `TypeError` | Usually, the browser gave the add-in no response or only part of one: the network blocks the host, the CORS headers are missing, or the server redirects. |
| `url_refused` | The `url` is not a valid HTTPS URL. |
| `sha256_mismatch` | The file does not match the entry's `sha256`. |
| `sha256_malformed` | The entry's `sha256` is not 64 hexadecimal characters. |
| `invalid zip` | The file starts like a zip file, and the add-in can't read it as one. |
| `no SKILL.md` | The file is empty, or it is a zip file whose `SKILL.md` is missing or empty. The add-in looks for `SKILL.md` at the top of the zip file, or in a single folder that holds everything in the zip file. |
| `spec has neither content nor url` | The entry's `content` and `url` are both missing or empty. |
| `other_error` | Any other failure, such as `content` that isn't valid base64. `exception.type` holds the error's name. |
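
Several of these failures depend only on the entry and the file, so you can
look for them before you publish. The sketch below approximates those checks
and isn't the add-in's validator. The `preflight` name and the order of the
checks are the sketch's own.

```python
import hashlib
import io
import re
import zipfile
from urllib.parse import urlparse


def preflight(entry, data):
    """Return a likely `reason`, or None (hypothetical)."""
    content, url = entry.get("content"), entry.get("url")
    if not content and not url:
        return "spec has neither content nor url"
    if not content:
        parsed = urlparse(url)
        if parsed.scheme != "https" or not parsed.netloc:
            return "url_refused"
    digest = entry.get("sha256")
    if digest is not None:
        if not re.fullmatch(r"[0-9a-fA-F]{64}", digest):
            return "sha256_malformed"
        if hashlib.sha256(data).hexdigest() != digest.lower():
            return "sha256_mismatch"
    if not data:
        return "no SKILL.md"
    if data.startswith(b"PK"):  # The file starts like a zip file.
        try:
            with zipfile.ZipFile(io.BytesIO(data)) as archive:
                names = archive.namelist()
                tops = {name.split("/")[0] for name in names}
                path = "SKILL.md"
                if path not in names and len(tops) == 1:
                    # A single folder holds everything in the zip file.
                    path = f"{tops.pop()}/SKILL.md"
                if path not in names or not archive.read(path):
                    return "no SKILL.md"
        except zipfile.BadZipFile:
            return "invalid zip"
    return None


print(preflight({"url": "http://example.com/s.zip"}, b"x"))  # url_refused
```

Network, CORS, and timeout failures show up only when a pane downloads the
file, so this kind of check can't catch them.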

To remove every skill, return an empty `skills` array. If a response has
no `skills` key, the add-in keeps the skills that it has.

Serve the bootstrap response with `Cache-Control: no-store`, so that no
cache between the add-in and the endpoint answers with an older copy. A cache
can also store a response that has `Last-Modified` and no `Cache-Control`.
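
The sketch below shows the difference between an empty array and a missing
key, along with the cache header. The `bootstrap_response` helper is
hypothetical, and it leaves out authentication, CORS, and every other setting
that a real bootstrap response carries.

```python
import json


def bootstrap_response(skills=None):
    """Return (headers, body) for the skills part only (hypothetical helper).

    Pass None to omit the key, so panes keep the skills they have.
    Pass [] to remove every skill.
    """
    payload = {}
    if skills is not None:
        payload["skills"] = skills
    headers = {
        "Content-Type": "application/json",
        "Cache-Control": "no-store",  # No cache may answer with an older copy.
    }
    return headers, json.dumps(payload)


print(bootstrap_response([])[1])  # {"skills": []}
print(bootstrap_response()[1])  # {}
```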

### Deploy to Outlook

Outlook requires a separate manifest file from Excel, PowerPoint, and
Word. Microsoft uses a different add-in schema for mail applications, so
the two cannot be combined into one file. When you tell the setup wizard
you are deploying to Outlook, it generates a second file named
`manifest-outlook.xml` alongside `manifest.xml`. Upload each file as its
own custom app in the steps below.

Claude for Outlook reads mail and calendar data through Microsoft Graph,
which requires a one-time tenant-wide grant from a Global Administrator or a
Cloud Application Administrator, regardless of which platform serves the model. Complete the
[Microsoft Graph admin consent](/docs/office-agents/outlook#grant-microsoft-graph-consent)
step before deployment so users are not prompted individually. The Graph
token stays in the user's Outlook client and is never sent to your
gateway or to Anthropic.

If your organization's policy does not permit consenting to a third-party
multi-tenant application, register your own single-tenant Entra
application with the same delegated Graph permissions and provide its
client ID to the setup wizard as `graph_client_id`. See
[Use your own Entra app instead](/docs/office-agents/outlook#use-your-own-entra-app-instead).

> [!NOTE]
>
> Claude for Outlook on third-party platforms supports Claude Opus 4.7 and
> later and Claude Sonnet 5 and later. Earlier model generations are not
> available on the Outlook surface. If your connection doesn't offer one of
> these models under an ID that Outlook accepts, messages in Outlook can fail.
> See
> [Outlook messages fail or the model menu is missing](#outlook-messages-fail-or-the-model-menu-is-missing).

### Deploy to Microsoft 365

After the wizard generates your manifest files:

**1. Upload the manifest**

Open the Microsoft 365 Admin Center and go to Settings, Integrated
apps, Upload custom apps. Select "Office Add-in" as the app type,
then upload the `manifest.xml` file. If you are deploying Outlook,
repeat this step with `manifest-outlook.xml` as a second custom app.

**2. Choose who gets the add-in**

If all users share the same configuration, select "Entire
organization". If you wrote per-user attributes, assign to "Specific
users/groups" matching exactly who was configured. Anyone else would open
the add-in with no configuration. For Bedrock direct, this choice does
not limit who can use the AWS role. See
[Limit who can assume the Bedrock role](#limit-who-can-assume-the-bedrock-role).

**3. Finish deployment**

Accept permissions and finish deployment.

The add-in can take up to 72 hours to appear for the users you assigned, and
they may need to restart Excel, PowerPoint, Word, or Outlook to see it. In
Excel, PowerPoint, and Word, it appears under Tools, Add-ins on Mac or under
Home, Add-ins on Windows. In Outlook, it appears in the message ribbon when an
email is open.

Custom manifest deployment is where most issues surface: the add-in does
not appear, users see old configuration after an update, or sign-in
fails. Run `/claude-for-msft-365-install:debug` to diagnose these, or to
sideload and validate a manifest locally before a tenant-wide upload.

> [!NOTE]
>
> Start with a pilot group to confirm functionality, then widen
> assignment. You can change assignment later without redeploying. If the
> [enterprise application requires assignment](#limit-who-can-assume-the-bedrock-role),
> assign the new users there too.

## Manage the add-in from the Enterprise Admin Console

If you manage Claude Desktop from the
[Enterprise Admin Console](/docs/third-party/claude-desktop/admin-console), you
can manage Claude for Microsoft 365 there too. For the requirements and the
steps for admins and members, see
[Manage Claude for Microsoft 365 from the Enterprise Admin Console](/docs/office-agents/admin-console).

## Connection instructions for end users

### LLM gateway

**1. Open the add-in**

Open Excel, PowerPoint, Word, or Outlook and launch the Claude add-in.

**2. Select your connection mode**

On the sign-in screen, select "Cloud provider or gateway". Then
choose your connection: Gateway, Vertex, Bedrock, or Azure. Contact
your IT team for connection details if you're unsure which one to
select.

**3. Enter your credentials**

For Gateway, enter the gateway URL (HTTPS base URL of your LLM
proxy, for example
`https://llm-gateway.example.com`) and the API token your IT team
provided. By default the add-in sends the token in the `x-api-key`
header with every request. If your admin set
`gateway_auth_header: authorization` in the manifest, the add-in
sends `Authorization: Bearer <token>` instead.

**4. Connect**

The add-in checks the connection by sending a test request to the
gateway. On success, you see the main add-in experience.

Your credentials are stored locally in your browser's localStorage
within the add-in's sandboxed iframe and are not synced to Anthropic's
servers. Because the Office add-in runs in a sandboxed iframe within
Microsoft applications, it cannot use your OS keychain the way Claude
Code does. Only enter gateway-issued tokens, not raw cloud-provider
credentials.

In this path, every request travels from the add-in to your gateway,
which forwards it to the provider you configured.

![Requests flow from the add-in to your LLM gateway, which forwards them to the configured model provider.](https://mintcdn.com/claude-ai/ipa6YoLZhjD3jbxx/images/office-agents/architecture/gateway.png?fit=max\&auto=format\&n=ipa6YoLZhjD3jbxx\&q=85\&s=976e2b8375a78a9f4c8996378ae20970)

LLM gateway request flow: the add-in calls your gateway, which routes to your chosen provider.

### Bedrock, Vertex AI, or Foundry direct

**1. Open the add-in**

Open Excel, PowerPoint, Word, or Outlook and launch the Claude add-in.

**2. Authenticate**

* For Bedrock, sign in with your Microsoft work account. The add-in uses
  your Entra ID token to assume the AWS role your admin configured, so no
  separate AWS credentials are needed.
* For Vertex AI, sign in with the Google account your admin authorized
  via the Google OAuth client created during setup.
* For Foundry, the add-in connects automatically if your admin
  pre-filled the Azure resource name and API key. If your admin enabled
  keyless sign-in, the add-in uses your Microsoft work account and no
  key is involved. Otherwise, enter the values your IT team provided
  and select Connect.

**3. Start working**

The add-in reads the configuration your admin provisioned and
connects to Bedrock, Vertex AI, or Foundry directly.

If you see an error at sign-in, confirm with your IT team that your
account is in the group assigned to the add-in and, if your organization
requires it, assigned to the add-in's enterprise application in
Microsoft Entra ID.

In a direct connection, the add-in authenticates with your identity
provider and calls the model provider without an intermediary gateway.
The flow differs by provider.

Bedrock direct uses your Microsoft Entra ID token to assume an AWS role,
then calls Amazon Bedrock.

![The add-in uses a Microsoft Entra ID token to assume an AWS role and call Amazon Bedrock directly.](https://mintcdn.com/claude-ai/ipa6YoLZhjD3jbxx/images/office-agents/architecture/bedrock-direct.png?fit=max\&auto=format\&n=ipa6YoLZhjD3jbxx\&q=85\&s=bbe758f1aa98dd9107b70e64ee8f61e9)

Bedrock direct flow: the add-in exchanges an Entra ID token for an AWS role, then calls Bedrock.

Vertex AI direct authenticates through Google OAuth, then calls Vertex
AI.

![The add-in authenticates through Google OAuth and calls Google Cloud Vertex AI directly.](https://mintcdn.com/claude-ai/ipa6YoLZhjD3jbxx/images/office-agents/architecture/vertex-direct.png?fit=max\&auto=format\&n=ipa6YoLZhjD3jbxx\&q=85\&s=8a4e18c03443de0a47988c1c0a836656)

Vertex AI direct flow: the add-in authenticates with Google OAuth, then calls Vertex AI.

### Foundry direct without an API key

Instead of a shared resource key, each user can authenticate to your
Foundry resource with their own Microsoft Entra ID token. The add-in
acquires the token through Nested App Authentication inside Office,
sends it to `<resource>.services.ai.azure.com` as `Authorization: Bearer`,
renews it silently before it expires, and re-authenticates once if Azure
rejects a token early. No key is embedded in the manifest, and for a user who
connects this way, no key is stored on the device.

Keyless sign-in uses the same Entra app registration as Claude Desktop's
in-app Foundry sign-in (`inferenceFoundryClientId`), with the add-in's
redirect URI added. To set it up:

1. In your Entra app registration, add the **Azure Cognitive Services**
   delegated permission `user_impersonation` and grant admin consent.
   Register the add-in's redirect URI as described in
   [Use your own Entra app instead](/docs/office-agents/outlook#use-your-own-entra-app-instead).
2. Grant the users or groups who will sign in the **Cognitive Services
   User** role on the Foundry resource. The add-in uses this role only to
   send requests to your Claude deployments, but the role gives these users
   more than that in Azure: they can also list the resource's API keys and
   use every other data action on the resource, such as reading agent
   threads and messages or reading connection credentials. An API key gives
   full access to the resource. Review
   [the Cognitive Services User entry in Microsoft's list of built-in AI roles](https://learn.microsoft.com/en-us/azure/role-based-access-control/built-in-roles/ai-machine-learning)
   before you assign it.
3. Put these parameters in the manifest URL (no `azure_api_key`):

| Parameter | Value |
| - | - |
| `azure_resource_name` | Your Foundry resource name. |
| `entra_sso` | `1` |
| `graph_client_id` | The application (client) ID of your Entra app registration. |
| `entra_scope` | `https://cognitiveservices.azure.com/.default` |
| `gateway_auth_source` | `entra` |

When `gateway_auth_source=entra` is set, the add-in ignores any
`azure_api_key` it receives: the administrator chose keyless sign-in.
Each user sees a Microsoft sign-in prompt if silent sign-in is not
available. On a first sign-in, the add-in then connects automatically.
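
As a sketch of how the five keyless parameters fit into one URL, the code
below encodes them as a query string. The base URL, resource name, and client
ID are placeholders: use the URL from your generated manifest. It assumes the
URL is stored in the manifest's XML, where `&` has to be written as `&amp;`.

```python
from urllib.parse import urlencode
from xml.sax.saxutils import escape


def keyless_manifest_url(base_url, resource_name, client_id):
    """Build the URL with no `azure_api_key` (hypothetical helper)."""
    query = urlencode({
        "azure_resource_name": resource_name,
        "entra_sso": "1",
        "graph_client_id": client_id,
        "entra_scope": "https://cognitiveservices.azure.com/.default",
        "gateway_auth_source": "entra",
    })
    return f"{base_url}?{query}"


# Placeholder values.
url = keyless_manifest_url(
    "https://addin.example.com/pane",
    "my-foundry-resource",
    "00000000-0000-0000-0000-000000000000",
)
print(escape(url))  # escape() rewrites each & as &amp; for use in XML.
```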

A user who connected with the API key before you made this change keeps that
connection, and the add-in keeps sending the stored key, until the user logs
out. Move those users to keyless sign-in in this order.

**1. Deploy the updated manifest**

Wait until it reaches those users.

**2. Ask them to log out and sign in again**

Logging out deletes saved Claude for Outlook conversations and writing
style, so tell them that first. See
[Change or update your gateway connection](#change-or-update-your-gateway-connection).

**3. Regenerate the key**

Regenerate it in the Azure portal under Keys and Endpoint, so that a stored
copy no longer works.

### Route Foundry direct through your own gateway

If your organization reaches Microsoft Foundry through a gateway or proxy
it operates, such as Azure API Management, set `azure_base_url` to that
gateway's base URL, path included. The add-in then sends every Foundry
request to `<azure_base_url>/v1/messages` instead of
`https://<resource>.services.ai.azure.com/anthropic/v1/messages`, with
the same credential and headers it would send to the resource: the API
key as `x-api-key`, or each user's Microsoft Entra ID token as
`Authorization: Bearer` with keyless sign-in. `azure_resource_name` is
still required and names the resource behind the gateway.
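
To see what your gateway should expect, the URL and credential choice can be
sketched as follows. The function and sample values are hypothetical, it shows
only the credential header, and it assumes `azure_base_url` has no trailing
slash.

```python
def foundry_target(resource, credential, keyless=False, azure_base_url=None):
    """Return (url, credential header). Hypothetical model of the routing."""
    # Assumption: azure_base_url has no trailing slash.
    base = azure_base_url or f"https://{resource}.services.ai.azure.com/anthropic"
    if keyless:
        headers = {"Authorization": f"Bearer {credential}"}  # Entra ID token
    else:
        headers = {"x-api-key": credential}  # API key
    return f"{base}/v1/messages", headers


# Placeholder resource name, token, and gateway URL.
url, headers = foundry_target(
    "my-resource",
    "TOKEN",
    keyless=True,
    azure_base_url="https://ai-gateway.example.com/foundry/anthropic",
)
print(url)  # https://ai-gateway.example.com/foundry/anthropic/v1/messages
```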

Use the same value you would set as Claude Code's
`ANTHROPIC_FOUNDRY_BASE_URL`. The URL must use HTTPS. Because the add-in
calls the gateway from the browser, the gateway must meet the
[CORS requirements](#cors-requirements), and your network must allow its
domain as listed in the [network allowlist](#network-allowlist). On this
path the add-in also sends the `anthropic-beta` header, and with keyless
sign-in the `authorization` header, so the gateway's CORS preflight must
allow both and the gateway must forward `anthropic-beta` to Foundry.

Users who connected before you set `azure_base_url` keep their direct
connection until they log out and sign in again, as described in
[Change or update your gateway connection](#change-or-update-your-gateway-connection).
Until the setup wizard accepts this key, add `azure_base_url` to the
generated manifest URL by hand, or deliver it per user through a bootstrap
endpoint.

The following manifest parameters configure this path.

| Parameter | Value |
| - | - |
| `azure_resource_name` | Your Foundry resource name. |
| `azure_base_url` | The gateway base URL, for example `https://ai-gateway.example.com/foundry/anthropic`. |
| `azure_api_key` | The key the gateway expects as `x-api-key`. Omit it with keyless sign-in. |
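
If you add `azure_base_url` by hand, one way to
script that edit is sketched below. The `set_manifest_param` helper and the
sample manifest URL are hypothetical, and it assumes you copy the URL out of
the manifest's XML with `&amp;` between parameters.

```python
from urllib.parse import parse_qsl, urlencode, urlsplit, urlunsplit
from xml.sax.saxutils import escape, unescape


def set_manifest_param(xml_url, key, value):
    """Add or replace one query parameter (hypothetical helper)."""
    parts = urlsplit(unescape(xml_url))  # Assumption: input is XML-escaped.
    params = dict(parse_qsl(parts.query, keep_blank_values=True))
    params[key] = value
    return escape(urlunsplit(parts._replace(query=urlencode(params))))


gateway = "https://ai-gateway.example.com/foundry/anthropic"
if urlsplit(gateway).scheme != "https":
    raise ValueError("azure_base_url must use HTTPS")

# Placeholder manifest URL.
original = "https://addin.example.com/pane?azure_resource_name=res&amp;entra_sso=1"
updated = set_manifest_param(original, "azure_base_url", gateway)
print(updated)
```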

### Route Vertex AI direct through your own gateway

If your organization reaches Vertex AI through a gateway or proxy it
operates, set `gcp_base_url` to that gateway's base URL, API version
included. Each user still signs in with Google, and the add-in keeps the
Vertex AI request format, but it sends every request to
`<gcp_base_url>/projects/<project>/locations/<region>/publishers/anthropic/models/<model>:rawPredict`,
or `:streamRawPredict` for streaming responses, instead of
`https://<region>-aiplatform.googleapis.com/v1/...`, with the user's
Google access token as `Authorization: Bearer`. Google sign-in and token
refresh still go to `accounts.google.com` and `oauth2.googleapis.com`.
`gcp_project_id`, `google_client_id`, and `google_client_secret` are
still required, and `gcp_region` still names the region in the request
path.
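
The sketch below fills in that template so you can check it against your
gateway's routes. The function name, project, region, and model ID are
placeholders, and it assumes `gcp_base_url` has no trailing slash.

```python
def vertex_gateway_url(gcp_base_url, project, region, model, stream=False):
    """Fill in the request URL template (hypothetical helper)."""
    method = "streamRawPredict" if stream else "rawPredict"
    # Assumption: gcp_base_url ends with the API version and no slash.
    return (
        f"{gcp_base_url}/projects/{project}/locations/{region}"
        f"/publishers/anthropic/models/{model}:{method}"
    )


# Placeholder project, region, and model ID.
url = vertex_gateway_url(
    "https://ai-gateway.example.com/vertex/v1",
    "my-project",
    "REGION",
    "MODEL_ID",
    stream=True,
)
print(url)
```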

Use the same value you would set as Claude Code's
`ANTHROPIC_VERTEX_BASE_URL`. The URL must use HTTPS. Because the add-in
calls the gateway from the browser, the gateway must meet the
[CORS requirements](#cors-requirements), and your network must allow its
domain as listed in the [network allowlist](#network-allowlist). On this
path the add-in sends the same headers it sends to Vertex AI:
`authorization`, `content-type`, `accept`, and `user-agent`. The token
the gateway receives is the user's Google OAuth token with the
`cloud-platform` scope, so the gateway should forward it to Vertex AI
and not store it.

Users who connected before you set `gcp_base_url` keep their direct
connection until they log out and sign in again, as described in
[Change or update your gateway connection](#change-or-update-your-gateway-connection).
Until the setup wizard accepts this key, add `gcp_base_url` to the
generated manifest URL by hand, or deliver it per user through a bootstrap
endpoint.

The following manifest parameters configure this path.

| Parameter | Value |
| - | - |
| `gcp_project_id` | Your Google Cloud project ID. |
| `gcp_region` | The Vertex AI region, or `global`. |
| `gcp_base_url` | The gateway base URL, for example `https://ai-gateway.example.com/vertex/v1`. |

### Change or update your gateway connection

If your gateway API token expires or your IT team provides a new URL, log
out and sign in again with your new credentials. This applies to LLM
gateway, Bedrock, Vertex AI, and Foundry direct connections alike. A bootstrap
endpoint can change some details with no log-out: the token or URL of an LLM
gateway connection, and the API key of a Foundry connection to the same
resource.

Logging out deletes saved Claude for Outlook conversations, your writing
style, and what Claude has learned about your writing, for every account
that has used Claude on the device. This happens whether you log out in
Outlook or in another Office app that shares Outlook's storage. The add-in asks
you to confirm first, and deleted data can't be recovered. See
[Outlook data deleted when a sign-in ends](/docs/office-agents/data-storage#outlook-data-deleted-when-a-sign-in-ends).

Conversations in Excel, PowerPoint, and Word aren't deleted. If you sign in
with a different gateway URL, Foundry resource, Google Cloud project, or AWS
account, they stop appearing in chat history until you sign in with the
earlier details again. The same happens when your IT team adds or removes a
gateway in front of Foundry or Vertex AI.

When a bootstrap endpoint delivers a new LLM gateway URL, the change deletes
nothing, but conversations in every app, including Outlook, stop appearing in
chat history until the URL changes back.

In each of these cases, the conversations that stop appearing still count
toward the 50 that each app keeps, so the oldest are deleted as new ones are
saved. See [Data retention](/docs/office-agents/data-storage#data-retention).

Logging out also removes the stored token or key and connector sign-ins, and
it can sign out other Claude panes on the same device. See
[Sign-in and credentials](/docs/office-agents/data-storage#sign-in-and-credentials).

To log out, select More options, then Logout.

## Gateway requirements for IT teams

The Office add-ins support the same three API formats as Claude Code.
Set `gateway_api_format` in your add-in manifest to specify which format
your gateway uses.

### CORS requirements

The add-in's task pane loads from `https://pivot.claude.ai`. Every
request to your gateway is cross-origin, and the browser silently
discards responses lacking CORS headers.

Your gateway must return `Access-Control-Allow-Origin: https://pivot.claude.ai`
(or `*`) on every response: GET, POST, OPTIONS, and all error responses.
Setting it only on the OPTIONS preflight is insufficient. For the
preflight, return `Access-Control-Allow-Headers` listing the request
headers the add-in sends, such as
`x-api-key, authorization, content-type, anthropic-version`. The `*`
wildcard does not cover the `Authorization` header per the Fetch
specification, so list it explicitly if you set
`gateway_auth_header: authorization`.
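
Most gateways expose these headers as configuration. As a minimal sketch of
the required behavior, assuming a gateway written as a Python WSGI app, a
wrapper could look like this. The `with_cors` name, the 204 status, and the
`Access-Control-Allow-Methods` value are assumptions.

```python
ALLOW_ORIGIN = ("Access-Control-Allow-Origin", "https://pivot.claude.ai")
ALLOW_HEADERS = "x-api-key, authorization, content-type, anthropic-version"


def with_cors(app):
    """Wrap a WSGI app so its responses allow the add-in (hypothetical)."""

    def wrapped(environ, start_response):
        if environ["REQUEST_METHOD"] == "OPTIONS":
            # Answer the preflight before the wrapped app checks any token.
            start_response("204 No Content", [
                ALLOW_ORIGIN,
                ("Access-Control-Allow-Methods", "GET, POST, OPTIONS"),
                ("Access-Control-Allow-Headers", ALLOW_HEADERS),
            ])
            return []

        def start_with_origin(status, headers, exc_info=None):
            # Drop any existing value so the header is sent only once.
            kept = [h for h in headers if h[0].lower() != ALLOW_ORIGIN[0].lower()]
            return start_response(status, kept + [ALLOW_ORIGIN], exc_info)

        # Covers success and error responses that the app itself returns.
        return app(environ, start_with_origin)

    return wrapped
```

An error produced outside the wrapped app, for example by a load balancer in
front of it, still needs the header added at that layer.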

### Required endpoints

The endpoints your gateway must expose depend on which API format it
speaks.

**`gateway_api_format: anthropic` (default):**

| Endpoint | Description |
| - | - |
| `POST /v1/messages` | Send messages to Claude; supports both streaming and non-streaming responses. |
| `GET /v1/models` | List available models. |

**`gateway_api_format: bedrock`:**

| Endpoint | Description |
| - | - |
| `POST /model/{model-id}/invoke` | Send message and receive complete response. |
| `POST /model/{model-id}/invoke-with-response-stream` | Send message and receive streaming response. |

This format is a native Bedrock `InvokeModel` pass-through. `gateway_url` must
point at the pass-through prefix, for example `https://litellm.example.com/bedrock`.

**`gateway_api_format: vertex`:**

| Endpoint | Description |
| - | - |
| `POST /projects/{project}/locations/{region}/publishers/anthropic/models/{model-id}:rawPredict` | Send message and receive complete response. |
| `POST /projects/{project}/locations/{region}/publishers/anthropic/models/{model-id}:streamRawPredict` | Send message and receive streaming response. |

This format is a native Vertex AI pass-through. `gateway_url` must include the
API-version segment, for example `https://litellm.example.com/vertex_ai/v1`.
The format also requires `gcp_project_id` and `gcp_region` so the add-in can
build the path.

The add-in calls only the endpoints listed for your format. If your gateway
also forwards other paths, such as the Anthropic API's file and batch
endpoints, a user's gateway token can call them with the gateway's provider
credential.

To limit what a user's token can reach, give the gateway a provider
credential from a workspace, account, or project that you use only for this
gateway. Also expose only the listed endpoints to users' tokens. Match each
endpoint's full path, including the part of `gateway_url` before it, such
as `/bedrock`. Only the parts in braces vary. A route that matches only
the start of a path, such as `/v1/messages`, also forwards the paths
beneath it, such as `/v1/messages/batches`. Keep answering the browser's
`OPTIONS` preflight request on each of those paths, as the
[CORS requirements](#cors-requirements) describe. The browser sends it
without the token.
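
A minimal sketch of full-path matching for the three formats follows. The
`is_allowed` function is hypothetical, and it assumes the gateway has already
removed the query string and normalized the path, including any `..` segment.

```python
import re

PART = r"[^/]+"  # One path segment, for each part in braces.
VERTEX = rf"/projects/{PART}/locations/{PART}/publishers/anthropic/models/{PART}"
ENDPOINTS = {
    "anthropic": [("POST", "/v1/messages"), ("GET", "/v1/models")],
    "bedrock": [
        ("POST", rf"/model/{PART}/invoke"),
        ("POST", rf"/model/{PART}/invoke-with-response-stream"),
    ],
    "vertex": [
        ("POST", VERTEX + ":rawPredict"),
        ("POST", VERTEX + ":streamRawPredict"),
    ],
}


def is_allowed(api_format, prefix, method, path):
    """Hypothetical check. Assumes `path` is normalized and has no query."""
    return any(
        # OPTIONS passes on each listed path so the preflight can be answered.
        method in (allowed, "OPTIONS")
        # fullmatch rejects paths beneath a listed endpoint.
        and re.fullmatch(re.escape(prefix) + pattern, path) is not None
        for allowed, pattern in ENDPOINTS[api_format]
    )


print(is_allowed("anthropic", "", "POST", "/v1/messages"))  # True
print(is_allowed("anthropic", "", "POST", "/v1/messages/batches"))  # False
```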

### Required header

For `anthropic` format, the gateway must forward the `anthropic-version`
request header to the upstream provider.

For `bedrock` and `vertex` formats, the SDK places `anthropic_version`
in the request body instead. The gateway must preserve it there.

Failure to forward the header or preserve the body field may result in
reduced functionality or prevent the add-in from working.
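
One way to test this is to capture a request on each side of the gateway and
compare the version values. In the sketch below, `version_of` and the sample
requests are hypothetical, and `VERSION` stands for whatever value the add-in
sends.

```python
import json


def version_of(api_format, headers, body):
    """Read the API version from where each format carries it (hypothetical)."""
    if api_format == "anthropic":
        # HTTP header names are case-insensitive.
        lowered = {name.lower(): value for name, value in headers.items()}
        return lowered.get("anthropic-version")
    return json.loads(body).get("anthropic_version")  # bedrock and vertex


# Placeholder captures: this gateway rebuilt the body and lost the field.
incoming = version_of("bedrock", {}, '{"anthropic_version": "VERSION"}')
outgoing = version_of("bedrock", {}, '{"messages": []}')
print(incoming == outgoing)  # False
```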

### Authorization header

The add-in can send your gateway's authorization token in either the
`x-api-key` header or the `Authorization` header. The default is
`x-api-key`. To switch to `Authorization: Bearer`, set
`gateway_auth_header: authorization` in the manifest.
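
If you want the gateway to work with either setting, it can accept the token
from both headers. This sketch shows one way to do that; the function name and
the choice to prefer `x-api-key` when both are present are assumptions.

```python
def gateway_token(headers):
    """Return the token from either header, or None (hypothetical helper)."""
    lowered = {name.lower(): value for name, value in headers.items()}
    # Assumption: prefer the default header when a request carries both.
    if lowered.get("x-api-key"):
        return lowered["x-api-key"]
    scheme, _, token = lowered.get("authorization", "").partition(" ")
    return token if scheme.lower() == "bearer" and token else None


print(gateway_token({"x-api-key": "TOKEN"}))  # TOKEN
print(gateway_token({"Authorization": "Bearer TOKEN"}))  # TOKEN
```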

### Model discovery

For gateways using `gateway_api_format: anthropic`, the add-in discovers
available Claude models via `GET /v1/models` at sign-in and each time the
pane loads. Outlook offers only the listed models that it supports. See
[Outlook messages fail or the model menu is missing](#outlook-messages-fail-or-the-model-menu-is-missing)
for the model IDs that Outlook accepts.

If the response lists no Claude models, or the gateway refuses or doesn't
answer test requests to the listed models, the add-in usually prompts the
user for a model ID at sign-in. If a test request fails for a reason that
applies to the whole account, such as a 401 status, a budget limit, or a
server error, and no listed model works, sign-in stops with an error. If
`GET /v1/models` itself fails, sign-in stops with an error and the user
can't enter a model ID.
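
When you troubleshoot sign-in, these cases can be read as an ordered decision.
The sketch below is a simplified reading of this section, not the add-in's
code. The function, the result labels, and the outcome strings are
hypothetical.

```python
def sign_in_outcome(models_call_ok, test_results):
    """Approximate the sign-in result (hypothetical model).

    `test_results` holds one label for each listed Claude model:
    "ok", "refused", "no_answer", or "account_failure".
    """
    if not models_call_ok:
        return "error"  # GET /v1/models failed; no model ID prompt.
    if "ok" in test_results:
        return "connected"
    if "account_failure" in test_results:
        return "error"  # For example a 401, budget limit, or server error.
    return "prompt for model ID"  # The usual result, also for an empty list.


print(sign_in_outcome(True, []))  # prompt for model ID
print(sign_in_outcome(True, ["refused", "account_failure"]))  # error
```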

For `gateway_api_format: bedrock` and `gateway_api_format: vertex`, the
add-in uses a built-in model list and sends test requests until one model
responds, rather than calling `GET /v1/models`.

### Differences from Claude Code gateway setup

If your team already runs Claude Code through a gateway, the table
below summarizes how the Office add-in setup differs.

| Aspect | Claude Code | Office add-ins |
| - | - | - |
| Credential storage | OS keychain or environment variables | Browser localStorage (sandboxed iframe) |
| Auth configuration | Environment variables, settings file, helper scripts | Manual entry in add-in UI (gateway), Entra ID (Bedrock, keyless Foundry, Entra gateways managed from the Enterprise Admin Console), Google OAuth (Vertex AI), or Azure API key (Foundry) |
| Token refresh | Supports helper scripts for rotation | Automatic via a bootstrap endpoint (gateway), Entra ID (Bedrock, keyless Foundry, Entra gateways managed from the Enterprise Admin Console), or Google OAuth (Vertex AI); gateway tokens entered manually in the add-in UI require signing out and back in when they rotate |
| Custom model names | Configurable via environment variables | With `gateway_api_format: anthropic`, taken from your gateway's model list |

When gateway configuration comes from a bootstrap endpoint, the add-in
keeps the token current without user action. It calls the bootstrap
endpoint again about five minutes before the expiry declared in the
bootstrap response and applies the returned token to the running session.
If that call fails, the add-in tries again after about a minute, then at
growing intervals of up to 90 minutes, until a call succeeds.
While it retries, it also calls the endpoint before each message that a
user sends, at most once every 30 seconds.
If the gateway rejects a request as unauthorized before that expiry, the
add-in calls the bootstrap endpoint once and retries the request if the
token changed.
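
To estimate the load on your bootstrap endpoint, you can model this timing.
The following is a rough sketch with hypothetical function names. The five
minute and 30 second values come from this section.

```python theme={null}
from datetime import timedelta

REFRESH_LEAD = timedelta(minutes=5)
PER_MESSAGE_GAP = timedelta(seconds=30)


def refresh_at(expires_at):
    """Hypothetical helper: time of the scheduled refresh call."""
    return expires_at - REFRESH_LEAD


def may_call_before_message(now, last_call):
    """Hypothetical helper: allow at most one per-message call every 30 seconds."""
    return now - last_call >= PER_MESSAGE_GAP
```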

Gateway tokens entered manually in the add-in UI do not refresh
automatically. When one rotates, sign out and sign in again with the new
token, as described in
[Change or update your gateway connection](#change-or-update-your-gateway-connection).
Signing out deletes saved Claude for Outlook conversations. A bootstrap
endpoint keeps the token current, so users don't have to sign out.

## Connector requirements for IT teams

Connectors on a third-party platform are the remote MCP servers you list
in the `mcp_servers` configuration key or in the
[Enterprise Admin Console](/docs/office-agents/admin-console). The add-in calls
each server directly from the user's machine, with no Anthropic service in
between, so the server has to accept requests from a browser.

### List a server in `mcp_servers`

`mcp_servers` is a JSON array with one entry for each server. Set it in the
manifest to give everyone the same list, or return it from a bootstrap
endpoint to vary the list by user. In the manifest URL, URL-encode the JSON
and put it after `#`. See
[Keep credentials out of the manifest URL query string](#keep-credentials-out-of-the-manifest-url-query-string).

| Field | Required | Description |
| - | - | - |
| `url` | Yes | The server's MCP endpoint, as an `https` URL. The add-in sends every MCP request to it as a `POST`. |
| `label` | No | The name shown in the "Connectors" menu. Defaults to the URL's host and path. |
| `headers` | No | Header names and values sent with every MCP request to the server, such as a static API key. |
| `discover` | No | Whether users sign in to the server with OAuth. Defaults to `false` when the entry has `headers` and to `true` when it doesn't. |

The following example lists one server of each kind: OAuth sign-in, a static
header, and no authentication.

```json theme={null}
[
  { "url": "https://mcp.example.com/mcp", "label": "Research" },
  {
    "url": "https://tools.example.com/mcp",
    "label": "Internal tools",
    "headers": { "X-Api-Key": "sk-tools-xxxxx" }
  },
  { "url": "https://docs.example.com/mcp", "label": "Public docs", "discover": false }
]
```
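
To put a list like this in the manifest URL, encode it first. The following
is a minimal sketch. The `mcp_fragment` helper is hypothetical, and it
assumes the text after `#` uses the `key=value` form, so compare its output
with the other keys in your manifest URL.

```python theme={null}
import json
from urllib.parse import quote


def mcp_fragment(servers):
    """Hypothetical helper: build the text that goes after # in the URL."""
    for server in servers:
        if not server.get("url", "").startswith("https://"):
            raise ValueError("each entry needs an https url")
    compact = json.dumps(servers, separators=(",", ":"))
    # safe="" also encodes "/", which quote() leaves as is by default.
    # Assumption: the fragment uses the key=value form.
    return "mcp_servers=" + quote(compact, safe="")
```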

### Choose whether users sign in

The `discover` field decides what the add-in does with a server when it
loads.

* **`discover: true`**: the server appears in the "Connectors" menu with a
  "Connect" button, and the add-in sends it nothing until the user selects
  that button. Once the user has signed in, the add-in adds
  `Authorization: Bearer` with the user's token to every request, along with
  any `headers` you set. While it holds that token, it connects each time it
  loads.
* **`discover: false`**: the add-in connects as soon as it loads, with only
  the `headers` you set. Users see no "Connect" button. If the connection
  fails, the menu shows "Connection failed" and a retry button.

Set `"discover": false` on a server that needs no authentication. Such an
entry has no `headers`, so without the field the add-in offers a sign-in
that the server can't complete.
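
You can check a list before you deploy it by computing the value that each
entry ends up with. The following is a minimal sketch of the default rule.
The `effective_discover` helper is hypothetical.

```python theme={null}
def effective_discover(entry):
    """Hypothetical helper: True if the entry offers a "Connect" button."""
    if "discover" in entry:
        return entry["discover"]
    # Default: false with headers, true without.
    return "headers" not in entry


servers = [
    {"url": "https://mcp.example.com/mcp"},
    {"url": "https://tools.example.com/mcp", "headers": {"X-Api-Key": "sk-tools-xxxxx"}},
    {"url": "https://docs.example.com/mcp", "discover": False},
]
for server in servers:
    print(server["url"], effective_discover(server))
```

Only the first entry offers a sign-in. The third would offer one too if it
omitted `discover`.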

After you change `discover`, an add-in that is already running can keep
showing the old "Connect" button until it reloads. Ask users to restart
Excel, PowerPoint, Word, or Outlook, or to reload the page in Office on the
web.

A server that comes from the Enterprise Admin Console has no `discover`
field. With no headers, it always offers a sign-in. With headers and no
OAuth setting, it connects as soon as the add-in loads. See
[Check which MCP servers the add-in uses](/docs/office-agents/admin-console#check-which-mcp-servers-the-add-in-uses)
for the console servers that don't appear in the "Connectors" menu.

### OAuth sign-in requirements

For every server that offers "Connect", whether you list it in
`mcp_servers` or in the Enterprise Admin Console, the add-in runs the OAuth
2.0 authorization-code grant with PKCE from the browser. The server and its
authorization server must meet all of these requirements:

* **Metadata**: the server names its authorization server in OAuth
  protected-resource metadata, as in RFC 9728, or serves
  authorization-server metadata, as in RFC 8414, at
  `/.well-known/oauth-authorization-server` on its own origin. The add-in
  uses protected-resource metadata only if its `resource` is on the MCP
  server's origin, at the server's path or a parent of that path. It reads
  the first entry of `authorization_servers` and no other.
* **One origin**: `issuer`, `authorization_endpoint`, `token_endpoint`, and
  `registration_endpoint` all share the authorization server's scheme,
  host, and port. When the MCP server serves the metadata itself, that
  origin is the MCP server's own. The add-in refuses metadata that sends
  any of them to another origin.
* **HTTPS**: the authorization server uses `https`.
* **Open registration**: the metadata includes a `registration_endpoint`
  that accepts dynamic client registration, as in RFC 7591, for a public
  client with no secret. `mcp_servers` has no field for a client ID that
  you registered in advance. For a server in `mcp_servers` without open
  registration, set a static credential in `headers` instead.
* **Redirect URI**: the authorization server accepts
  `https://pivot.claude.ai/auth/gateway-callback`. See
  [Why sign-in redirects through pivot.claude.ai](#why-sign-in-redirects-through-pivot-claude-ai).
* **Resource parameter**: when the add-in uses protected-resource metadata,
  it sends that metadata's `resource` value as the `resource` parameter, as
  in RFC 8707, on its authorization and token requests. The authorization
  server accepts that parameter.
* **CORS**: the authorization server meets the
  [CORS requirements for connectors](#cors-requirements-for-connectors).

The authorization server can be on a different origin from the MCP server,
such as your identity provider's, if the MCP server names it in
protected-resource metadata. It has to meet each of these requirements, open
registration included. It also has to serve its own metadata, as in RFC 8414
or OpenID Connect Discovery, with an `issuer` that matches the entry in
`authorization_servers`.
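
You can check the metadata rules offline against the JSON documents that
your servers publish. The following is a minimal sketch for a server that
publishes protected-resource metadata. The helper names are hypothetical,
and comparing `issuer` as an exact string is an assumption. It doesn't test
registration, the redirect URI, or CORS.

```python theme={null}
from urllib.parse import urlsplit

DEFAULT_PORTS = {"https": 443, "http": 80}
ENDPOINTS = ("authorization_endpoint", "token_endpoint", "registration_endpoint")


def origin(url):
    """Return the scheme, host, and port of a URL."""
    parts = urlsplit(url)
    return parts.scheme, parts.hostname, parts.port or DEFAULT_PORTS.get(parts.scheme)


def resource_matches(server_url, resource):
    """Hypothetical check: same origin, at the server's path or a parent of it."""
    if origin(resource) != origin(server_url):
        return False
    parent = urlsplit(resource).path.rstrip("/")
    path = urlsplit(server_url).path.rstrip("/")
    # Compare whole path segments so that /mc isn't a parent of /mcp.
    return path == parent or path.startswith(parent + "/")


def metadata_problems(resource_metadata, server_metadata):
    """Hypothetical check: list the rules the authorization server breaks."""
    # Only the first entry of authorization_servers counts.
    auth_server = resource_metadata["authorization_servers"][0]
    problems = []
    if urlsplit(auth_server).scheme != "https":
        problems.append("authorization server doesn't use https")
    # Assumption: issuer must equal the entry exactly.
    if server_metadata.get("issuer") != auth_server:
        problems.append("issuer doesn't match authorization_servers")
    for field in ENDPOINTS:
        if field not in server_metadata:
            problems.append(f"{field} is missing")
        elif origin(server_metadata[field]) != origin(auth_server):
            problems.append(f"{field} is on another origin")
    return problems
```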

To sign users in through an identity provider that doesn't meet these
requirements, run your own authorization server that does, on the MCP
server's origin or on a separate origin. If the MCP server publishes
protected-resource metadata, that metadata must name this authorization
server. The add-in opens the server's authorization endpoint in the user's
browser, and the endpoint can redirect users to your identity provider. Your
authorization server then sends the browser to the redirect URI and issues
the tokens.

### CORS requirements for connectors

Every request to a connector comes from `https://pivot.claude.ai`, so the
browser discards any response that lacks CORS headers. A server can work
in Claude Desktop or Claude Code, which don't enforce CORS, and still fail
in the add-in.

The MCP server must do all of the following:

* Return `Access-Control-Allow-Origin: https://pivot.claude.ai` or `*` on
  every response, including errors. Without it, the add-in can't tell a
  `401` from a network failure.
* Answer the `OPTIONS` preflight with a 2xx status without asking for
  credentials.
* List in `Access-Control-Allow-Headers` each request header in the
  following table that applies to the server.
* If it assigns session IDs, return
  `Access-Control-Expose-Headers: Mcp-Session-Id` so that the add-in can
  read the ID and send it back.

| Request header | When the add-in sends it |
| - | - |
| `content-type` | Always |
| `mcp-protocol-version` | Always |
| `mcp-session-id` | After the server returns a session ID |
| `authorization` | After an OAuth sign-in, or when you set it in `headers` |
| Each name in the entry's `headers` | Always |

`Authorization` and `WWW-Authenticate` have extra rules:

* **`Authorization`**: in `Access-Control-Allow-Headers`, the `*` wildcard
  doesn't cover this header per the Fetch specification. List it explicitly
  if the server receives it.
* **`WWW-Authenticate`**: a server that names its protected-resource metadata
  only in this header of a `401`, and not at a well-known path, must also
  list the header in `Access-Control-Expose-Headers`. The address in the
  header must be on the MCP server's own origin, or the add-in ignores it.
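
The following is a minimal sketch of how an MCP server could derive its CORS
headers from these rules. The function names and flags are hypothetical, and
you still need to attach the results to responses in your own web framework.

```python theme={null}
ADDIN_ORIGIN = "https://pivot.claude.ai"


def preflight_headers(entry, uses_oauth, uses_sessions):
    """Hypothetical helper: headers for the 2xx reply to OPTIONS."""
    allowed = {"content-type", "mcp-protocol-version"}
    allowed.update(name.lower() for name in entry.get("headers", {}))
    if uses_sessions:
        allowed.add("mcp-session-id")
    if uses_oauth:
        # Listed by name because the * wildcard doesn't cover it.
        allowed.add("authorization")
    return {
        "Access-Control-Allow-Origin": ADDIN_ORIGIN,
        "Access-Control-Allow-Headers": ", ".join(sorted(allowed)),
    }


def response_headers(uses_sessions, metadata_only_in_401):
    """Hypothetical helper: headers for every other response, errors included."""
    headers = {"Access-Control-Allow-Origin": ADDIN_ORIGIN}
    exposed = []
    if uses_sessions:
        exposed.append("Mcp-Session-Id")
    if metadata_only_in_401:
        exposed.append("WWW-Authenticate")
    if exposed:
        headers["Access-Control-Expose-Headers"] = ", ".join(exposed)
    return headers
```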

For a server that users sign in to, the authorization server needs CORS
too:

* **Metadata and token endpoints**: return `Access-Control-Allow-Origin`.
  The browser sends no preflight for these requests.
* **Registration endpoint**: return `Access-Control-Allow-Origin`, answer
  the preflight, and allow `content-type`. If the endpoint is on the MCP
  server's own origin, also allow each name in the entry's `headers`.

### Test the CORS preflight for a connector

To check how a server answers the browser's CORS preflight, send one from
your terminal. The following command asks for the two headers that the
add-in sends to every server. In `Access-Control-Request-Headers`, add each
other header from the table in
[CORS requirements for connectors](#cors-requirements-for-connectors) that
applies to the server.

```bash theme={null}
curl -si -X OPTIONS https://mcp.example.com/mcp -H "Origin: https://pivot.claude.ai" -H "Access-Control-Request-Method: POST" -H "Access-Control-Request-Headers: content-type,mcp-protocol-version"
```

The response needs all of the following:

* A 2xx status
* `Access-Control-Allow-Origin` set to `https://pivot.claude.ai` or `*`
* An `Access-Control-Allow-Headers` value that covers every name you sent

This command checks the preflight only. The responses to the `POST`
requests need their own CORS headers.
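
To automate the check, you can pass the preflight's status and headers to a
small validator. The following is a minimal sketch with a hypothetical
`preflight_problems` helper. It assumes that you have already sent the
request and collected the response headers in a dictionary.

```python theme={null}
def preflight_problems(status, headers, requested):
    """Hypothetical helper: list what a preflight response is missing."""
    lowered = {name.lower(): value for name, value in headers.items()}
    problems = []
    if not 200 <= status < 300:
        problems.append(f"status {status} isn't 2xx")
    if lowered.get("access-control-allow-origin") not in ("https://pivot.claude.ai", "*"):
        problems.append("origin isn't allowed")
    listed = lowered.get("access-control-allow-headers", "")
    allowed = {name.strip().lower() for name in listed.split(",")}
    for name in (item.lower() for item in requested):
        # The * wildcard covers every header except authorization.
        covered_by_wildcard = "*" in allowed and name != "authorization"
        if name not in allowed and not covered_by_wildcard:
            problems.append(f"{name} isn't allowed")
    return problems
```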

### Microsoft 365 connector

The Microsoft 365 connector that Anthropic hosts at
`microsoft365.mcp.claude.com` isn't supported in the add-ins on a
third-party platform. If you list it in `mcp_servers`, users can't connect
to it, and no setting on your side changes that.

Leave the connector out of `mcp_servers`. Removing it doesn't affect Claude
Desktop, which reads its own `managedMcpServers` key. See
[Connect to Microsoft 365](/docs/third-party/claude-desktop/connectors-m365).
The add-ins skip the Microsoft 365 entries that the Enterprise Admin Console
sets up for Claude Desktop, so they don't appear in the "Connectors" menu.

To sign users in to your own MCP server through Microsoft Entra ID, run an
authorization server that meets the
[OAuth sign-in requirements](#oauth-sign-in-requirements) and redirects
users to Entra ID. Entra ID doesn't offer dynamic client registration, so
the MCP server can't name Entra ID itself as its authorization server.

## Example gateway configuration with LiteLLM

> [!WARNING]
>
> LiteLLM PyPI versions 1.82.7, 1.82.8, and 1.107.0 contained
> credential-stealing malware. Don't install these versions. For part of
> October 21, 2026, LiteLLM's Docker images tagged `v1.107.0`, `latest`,
> `main-latest`, and `main-stable` also pointed to a compromised image. If
> you installed one of these versions, or pulled or started one of those
> images that day, treat that system as compromised.
> Before you run anything else on it, follow LiteLLM's steps for the
> [March 2026 incident](https://docs.litellm.ai/blog/security-update-march-2026)
> or the
> [October 2026 incident](https://docs.litellm.ai/blog/security-incident-oct-21-2026),
> which include rotating every credential the system could reach.

LiteLLM is a third-party proxy service. Anthropic does not endorse,
maintain, or audit LiteLLM's security or functionality. This section is
informational and may become outdated. Use it at your own discretion.

The example configurations below route Office add-in requests through
LiteLLM to Anthropic, Bedrock, Vertex AI, or Microsoft Foundry on Azure.

Each configuration reads a master key from the `LITELLM_MASTER_KEY`
environment variable, so set it before you start the proxy. A LiteLLM proxy
with no master key accepts every request without authentication.

Before users connect, secure the gateway:

* **Version**: run a current stable LiteLLM release, pinned to an exact
  version or image digest instead of `latest`, and upgrade when LiteLLM
  publishes a security fix. Older releases have known flaws, including ones
  that let callers run commands on the gateway host.
* **Master key**: generate a long random value that starts with `sk-`,
  keep it in your secret manager, and give it to administrators only.
  Anyone who holds it has full admin access to the proxy.
* **User tokens**: create a
  [virtual key](https://docs.litellm.ai/docs/proxy/virtual_keys) for each
  user or team, and give users that key as the add-in's gateway token. Don't
  store it in an extension attribute, as
  [Keep credentials out of extension attributes](#keep-credentials-out-of-extension-attributes)
  describes.
  Virtual keys need a database connected to the proxy. Don't assign these
  keys to a proxy admin user, because a key owned by a proxy admin can call
  LiteLLM's admin endpoints.
* **Other paths**: LiteLLM's
  [pass-through routes](https://docs.litellm.ai/docs/pass_through/anthropic_completion)
  can forward any provider path with the gateway's provider credential, and
  they need no entry in `config.yaml`. Give the gateway a provider
  credential that you use only for this gateway, as
  [Required endpoints](#required-endpoints) describes.
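
One way to generate the master key is with a cryptographically secure random
source. The following is a minimal sketch. The `new_master_key` helper is
hypothetical, and the 32-byte length is an assumption, so follow your own
policy if it sets one.

```python theme={null}
import secrets


def new_master_key(num_bytes=32):
    """Hypothetical helper: return a random key that starts with sk-."""
    # Assumption: 32 random bytes, written as 64 hexadecimal characters.
    return "sk-" + secrets.token_hex(num_bytes)


if __name__ == "__main__":
    print(new_master_key())
```

Store the output in your secret manager, and inject it as
`LITELLM_MASTER_KEY` instead of writing it into `config.yaml`.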

### Route to Anthropic directly

Use this `config.yaml` to point the gateway at the Anthropic API.

```yaml theme={null}
model_list:
  - model_name: claude-opus-4-7
    litellm_params:
      model: anthropic/claude-opus-4-7
      api_key: os.environ/ANTHROPIC_API_KEY

litellm_settings:
  drop_params: true

general_settings:
  master_key: os.environ/LITELLM_MASTER_KEY
```

### Route to Amazon Bedrock

Use this `config.yaml` to route requests through Amazon Bedrock.

```yaml theme={null}
model_list:
  - model_name: claude-opus-4-7
    litellm_params:
      model: bedrock/us.anthropic.claude-opus-4-7
      aws_region_name: us-east-1

litellm_settings:
  drop_params: true

general_settings:
  master_key: os.environ/LITELLM_MASTER_KEY
```

### Route to Google Cloud Vertex AI

Use this `config.yaml` to route requests through Vertex AI.

```yaml theme={null}
model_list:
  - model_name: claude-opus-4-7
    litellm_params:
      model: vertex_ai/claude-opus-4-7
      vertex_project: your-gcp-project-id
      vertex_location: us-east5

litellm_settings:
  drop_params: true

general_settings:
  master_key: os.environ/LITELLM_MASTER_KEY
```

### Route to Azure

Use this `config.yaml` to route requests through Microsoft Foundry.

```yaml theme={null}
model_list:
  - model_name: claude-opus-4-7
    litellm_params:
      model: azure_ai/claude-opus-4-7
      api_base: https://your-resource.services.ai.azure.com/anthropic
      api_key: os.environ/AZURE_API_KEY
      extra_headers:
        x-api-key: os.environ/AZURE_API_KEY

litellm_settings:
  drop_params: true

general_settings:
  master_key: os.environ/LITELLM_MASTER_KEY
```

For detailed setup instructions, see
[LiteLLM's Anthropic format documentation](https://docs.litellm.ai/).

## What Anthropic collects

Even when inference goes through your own infrastructure, the add-in
communicates with `pivot.claude.ai` to load its interface and with
`claude.ai/api/` to evaluate feature flags. These connections transmit
operational telemetry such as which features are used, performance
timings, and error rates, so Anthropic can maintain and improve the
add-in experience. They do not transmit your prompts or Claude's
responses. For members of an organization that manages the add-in from
the Enterprise Admin Console, they also carry account details, as
[What leaves the device](/docs/office-agents/data-storage#what-leaves-the-device)
describes.

When the add-in uses Amazon Bedrock or Google Cloud Vertex AI, directly
or through a gateway, Anthropic collects information in accordance with
that platform's terms, consistent with Anthropic's arrangements with
customers. Anthropic does not have access to a customer's AWS or Google
instance, including prompts or outputs it contains. Anthropic does not
train generative models with such content or use it for other purposes.
Anthropic can access metadata such as tool use and token counts, and
uses such metadata for analytic and product-improvement purposes.

When the add-in uses Microsoft Foundry, directly or through a gateway,
Anthropic operates the Claude models as an independent processor for
Microsoft, and Anthropic's data use terms apply. For deployments hosted
on Azure, Anthropic processes prompts and completions on Azure
infrastructure and stores retained content there. Retained content
includes content flagged by Anthropic's safety systems for Anthropic to
review. Operational data that contains no prompts or completions is
stored on Anthropic's systems outside Azure. Examples include safety
classifier scores, identifiers, and usage and billing data. For
deployments hosted on Anthropic, prompts and responses are
processed on Anthropic's infrastructure. See
[Claude in Microsoft Foundry](https://platform.claude.com/docs/en/build-with-claude/claude-in-microsoft-foundry)
for details.

For details on what your organization's gateway or cloud provider logs,
contact your IT team.

To route an audit trail, including prompts, tool inputs, tool
outputs, and document references, to your own infrastructure, see
[Configure a custom OpenTelemetry collector](/docs/office-agents/opentelemetry).
That page covers the `otlp_endpoint`, `otlp_headers`,
`otlp_resource_attributes`, and `otlp_attr_max_chars` configuration keys,
the CORS requirements for the collector endpoint, and the full span
reference.

## Why sign-in redirects through pivot.claude.ai

During Google sign-in for Vertex AI, MCP connector authorization, or
Microsoft admin consent, your identity provider redirects the browser to a
page on `pivot.claude.ai`. Security reviewers sometimes ask whether this
means access tokens for your cloud provider, connector, or mailbox pass
through Anthropic's servers. They do not. This section explains what the
redirect carries in each flow and why the page cannot obtain a token.
[Claude account sign-in](#claude-account-sign-in-uses-no-redirect) involves
no redirect.

### OAuth authorization-code redirects

Google sign-in for Vertex AI uses the OAuth 2.0 authorization-code grant
and redirects to `pivot.claude.ai/auth/callback`. MCP connector
authorization uses the same grant with a dedicated
`pivot.claude.ai/auth/gateway-callback` redirect. In each case, the URL
contains two query parameters:

* `code`: a one-time authorization code, not an access token
* `state`: a random value the add-in generated before sign-in started

The callback page is a static page served from `pivot.claude.ai`. It reads
those two parameters from the URL, shows a Copy button, and instructs you
to paste the value back into the add-in inside Office. The page has no
server-side logic that stores, forwards, or exchanges the code.

An authorization code on its own cannot be redeemed for an access token.
The token endpoint requires an additional secret that only the add-in
running on your machine holds:

* **MCP connector authorization**: a Proof Key for Code Exchange (PKCE)
  verifier. The add-in generates a random verifier locally, sends only its
  SHA-256 hash to the identity provider when sign-in starts, and keeps the
  verifier in browser session storage. The token endpoint rejects any
  exchange that does not present the original verifier.
* **Google sign-in for Vertex AI**: the `client_secret` belonging to the
  Google OAuth client your organization created during setup. This value
  is provisioned into the add-in's configuration on each user's machine
  and is sent only to `oauth2.googleapis.com` during token exchange.
  Anthropic does not have this value.

The add-in also verifies that the `state` value pasted back matches the
one it generated and stored locally before sign-in. A mismatch is
rejected. This prevents an attacker from tricking a user into completing
a sign-in the attacker initiated.
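
The following sketch shows why the code and `state` alone are not enough in
the PKCE flow. It follows the S256 method of RFC 7636 and is not the
add-in's own code. The function names and the random value lengths are
assumptions.

```python theme={null}
import base64
import hashlib
import secrets


def s256_challenge(verifier):
    """Base64url-encode the SHA-256 hash of the verifier, without padding."""
    digest = hashlib.sha256(verifier.encode("ascii")).digest()
    return base64.urlsafe_b64encode(digest).rstrip(b"=").decode("ascii")


def start_sign_in():
    """Hypothetical helper: split values into kept-local and sent-out."""
    # Assumption: 32 random bytes, which give a 43-character verifier.
    verifier = secrets.token_urlsafe(32)
    state = secrets.token_urlsafe(16)
    local = {"verifier": verifier, "state": state}
    sent = {
        "code_challenge": s256_challenge(verifier),
        "code_challenge_method": "S256",
        "state": state,
    }
    return local, sent


def state_matches(local, pasted_state):
    """Client-side check on the value that the user pastes back."""
    return secrets.compare_digest(local["state"].encode(), pasted_state.encode())


def verifier_matches(challenge, verifier):
    """Token-endpoint check: the verifier must hash to the stored challenge."""
    return secrets.compare_digest(challenge.encode(), s256_challenge(verifier).encode())
```

The verifier appears only in `local`. A party that sees the redirect URL or
the challenge can't derive the verifier from the hash.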

After the add-in exchanges the code, the resulting access and refresh
tokens are held in browser storage inside the Office add-in sandbox. The
add-in presents the access token only to the inference endpoint or MCP
server it was issued for, and presents the refresh token only to the OAuth
token endpoint. Each of these endpoints appears in the
[Network allowlist](#network-allowlist). These tokens never reach
`pivot.claude.ai`.

### Why the redirect cannot target localhost

Office add-ins run inside a sandboxed browser frame hosted by
Microsoft 365. There is no local web server to receive a loopback redirect, and the
browser tab that handles sign-in is isolated from the add-in frame's
storage. The redirect must therefore target a registered HTTPS URL, and
the callback page at `pivot.claude.ai` bridges the two contexts by
displaying the code for you to paste back into the add-in.

### Claude account sign-in uses no redirect

Signing in with a Claude account uses the OAuth 2.0 device authorization
grant, RFC 8628, instead of a redirect. The add-in requests a one-time
sign-in code from `claude.ai`, shows it in the task pane, and sends you to
`claude.ai` in your browser. It waits while you approve the sign-in there,
then obtains the access and refresh tokens directly from the `claude.ai`
token endpoint. During sign-in, no authorization code or token passes
through `pivot.claude.ai`, and there is nothing to paste back into the
add-in.
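
In RFC 8628, the waiting step is a polling loop against the token endpoint,
which is why no redirect is needed. The following is a generic sketch of
that loop from the RFC, not the add-in's own code. The `poll_for_tokens`
helper and its `request_token` callback, which stands in for the `POST` to
the token endpoint, are hypothetical.

```python theme={null}
import time


def poll_for_tokens(request_token, interval=5, sleep=time.sleep):
    """Hypothetical helper: poll until the user approves the sign-in.

    request_token is a hypothetical callback that returns the token
    endpoint's JSON response as a dictionary.
    """
    while True:
        sleep(interval)
        response = request_token()
        error = response.get("error")
        if error is None:
            return response
        if error == "slow_down":
            # RFC 8628 asks the client to add 5 seconds to the interval.
            interval += 5
        elif error != "authorization_pending":
            # For example, access_denied or expired_token ends the flow.
            raise RuntimeError(f"sign-in failed: {error}")
```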

### Microsoft admin-consent redirects

The Microsoft Graph consent link in
[Grant Microsoft Graph consent](/docs/office-agents/outlook#grant-microsoft-graph-consent)
uses Microsoft's
[admin-consent endpoint](https://learn.microsoft.com/en-us/entra/identity-platform/v2-admin-consent).
By Microsoft's specification, the redirect back to
`pivot.claude.ai/auth/callback` carries only the consent outcome: an
`admin_consent` boolean and the `tenant` ID. It never carries an access
token or an authorization code. The callback page displays a confirmation
message and nothing else.

The Microsoft Graph access token itself is obtained separately through
[Nested App Authentication](https://learn.microsoft.com/en-us/office/dev/add-ins/develop/enable-nested-app-authentication-in-your-add-in),
where the Office host brokers the token directly into the add-in on the
user's machine. The Microsoft Authentication Library (MSAL) caches it in
the browser's local storage, and the add-in calls `graph.microsoft.com`
directly. While a member is signed in to Claude for Outlook with an
organization that
[manages the add-in from the Enterprise Admin Console](/docs/office-agents/admin-console),
MSAL keeps new copies of this token only in memory. The Graph token never
reaches `pivot.claude.ai` or any other Anthropic endpoint.

### Identify Anthropic's Microsoft Entra application

The admin consent link and Nested App Authentication both use a single
multi-tenant application that Anthropic publishes in Microsoft Entra ID.
When you review the consent prompt or the resulting enterprise
application in your tenant, confirm it matches these values.

| Field | Value |
| - | - |
| Display name | Claude for Office |
| Application (client) ID | `c2995f31-11e7-4882-b7a7-ef9def0a0266` |
| Publisher | Anthropic, PBC (verified publisher) |
| Supported account types | Accounts in any organizational directory |

The add-in uses the following redirect URIs with this application. Each
one exists for a specific Microsoft sign-in path, and none of them
receives a Microsoft access token in the URL.

| Redirect URI | Platform | Purpose |
| - | - | - |
| `https://pivot.claude.ai/auth/callback` | Web | Admin consent confirmation page, which receives only `admin_consent` and `tenant` from Microsoft. Google sign-in for Vertex AI reuses this URI for its [OAuth authorization-code redirect](#oauth-authorization-code-redirects) |
| `https://pivot.claude.ai/msal-redirect.html` | Single-page application | MSAL response bridge for Office on the web, where the host cannot broker tokens natively |
| `brk-multihub://pivot.claude.ai` | Single-page application | Nested App Authentication broker on Office desktop and Mac |

### Verify this in your own environment

You can confirm every claim above with a network capture on a test
machine:

* The redirect to `pivot.claude.ai/auth/callback` carries `code` and
  `state`, or `admin_consent` and `tenant`, in the query string. For an
  MCP connector, the redirect to `pivot.claude.ai/auth/gateway-callback`
  carries `code` and `state`. No `access_token` parameter appears.
* The `POST` that exchanges the code goes to `oauth2.googleapis.com` for
  Vertex AI or to the connector's authorization server for an MCP
  connector, originates from the add-in frame, and includes the
  `client_secret` or `code_verifier` that never appeared in any request to
  `pivot.claude.ai`.
* A Claude account sign-in produces requests from the add-in frame to
  `claude.ai/v1/oauth/device_authorization` and `claude.ai/v1/oauth/token`,
  and no request to `pivot.claude.ai/auth/callback`.
* Microsoft Graph calls go directly to `graph.microsoft.com` with a
  bearer token that was issued by `login.microsoftonline.com` and never
  transited an Anthropic domain.
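
If your capture tool exports HAR files, you can script part of this review.
The following is a minimal sketch that looks for secret parameter names in
the query strings and bodies of requests to `pivot.claude.ai`. The helper
names and the list of parameters are assumptions, and the sketch doesn't
inspect request headers.

```python theme={null}
import json
from urllib.parse import parse_qs, urlsplit

# Assumption: these are the parameter names worth flagging.
SECRET_PARAMS = ("access_token", "client_secret", "code_verifier", "refresh_token")


def leaked_params(har):
    """Hypothetical helper: return (path, name) pairs sent to pivot.claude.ai."""
    findings = []
    for entry in har["log"]["entries"]:
        request = entry["request"]
        url = urlsplit(request["url"])
        if url.hostname != "pivot.claude.ai":
            continue
        query = parse_qs(url.query, keep_blank_values=True)
        body = request.get("postData", {}).get("text", "")
        for name in SECRET_PARAMS:
            if name in query or name in body:
                # Report the path only, so that no secret value is printed.
                findings.append((url.path, name))
    return findings


def scan_file(path):
    """Hypothetical helper: load a HAR file and scan it."""
    with open(path, encoding="utf-8") as har_file:
        return leaked_params(json.load(har_file))
```

An empty result means that none of these names appeared in those requests.
A HAR file can contain live tokens, so handle it as a secret.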

## Differences from signing in with a Claude account

When you sign in with a Claude account, the add-ins connect directly to
Anthropic, unless you sign in to an organization that manages them from
the Enterprise Admin Console. When you connect through a third-party
platform, the add-ins send inference requests to your organization's
infrastructure instead, and your IT team controls how that traffic is
routed and logged.

Some features work differently through third-party platforms, and
others aren't available. The third-party platform column also applies
to members of an organization that
[manages the add-in from the Enterprise Admin Console](/docs/office-agents/admin-console).

| Feature | Claude account | Third-party platform |
| - | - | - |
| Chat with your spreadsheet, deck, document, or email | Yes | Yes |
| Read and edit cells, slides, formulas, and document text | Yes | Yes |
| Read, search, and triage your mailbox and calendar (Outlook) | Yes | Yes |
| Connectors (S&P, FactSet, and others) | Yes | Yes: remote MCP servers your admin configures. There's no connector directory, and users can't add their own. |
| Working across apps | Yes | No |
| Dictation | Yes | No |
| Icon search in PowerPoint | Yes | No. Claude builds icons from shapes instead. |
| Skills | Yes | Yes: built-in skills, skills your admin provides, and skills users upload. |
| File uploads | Yes | Yes, but uploaded files aren't available to code execution. |
| Web search | Yes | Vertex AI direct, Foundry direct, and gateways the add-in detects as routing to Vertex AI, Foundry, or the Anthropic API, where the provider allows it. The add-in checks when it connects and when you change models. Not available on Bedrock. |
| Code execution | Yes | Foundry direct, and gateways the add-in detects as routing to Foundry or the Anthropic API, where the provider allows it, checked the same way. On Foundry, code execution needs a deployment hosted on Anthropic and isn't available on deployments hosted on Azure. Not available on Bedrock or Vertex AI. |

On a gateway using `gateway_api_format: anthropic`, the add-in infers the
upstream provider from the `id` in the gateway's response, so the gateway
must pass the provider's response ID through unchanged.

If your team needs a feature that isn't available on your path, talk to
your Claude admin about which sign-in path fits your organization.

## Troubleshooting

### "Connection refused" or network error

The gateway URL or cloud endpoint is unreachable from the user's
network. Verify the URL is correct, the service is running, and there
are no firewall or VPN restrictions blocking the connection. Check the
[Network allowlist](#network-allowlist) to confirm all required domains
are allowed.

### 400 or "Something went wrong with your request"

The gateway or cloud provider rejected the request. Select Copy error
details, or the copy icon, next to the error: the text under `Raw error`
shows the gateway's or provider's own message. Your gateway or provider logs
have more detail.

In Outlook, if the model menu is missing or that message doesn't explain the
error, see
[Outlook messages fail or the model menu is missing](#outlook-messages-fail-or-the-model-menu-is-missing).

### 401 Unauthorized, "Authentication failed", or "Invalid authentication token"

The auth token is invalid or expired. For gateway connections, confirm
the token with your IT team. For direct-cloud connections, verify each of
these:

* The user's Entra ID account is in the assigned group.
* The account is assigned to the
  [enterprise application](#limit-who-can-assume-the-bedrock-role), if that
  application requires assignment.
* The OIDC trust or OAuth client is configured correctly.

For Foundry with an API key, regenerate the key in the Azure portal under
Keys and Endpoint. For keyless
Foundry sign-in, confirm the Entra app has the Azure Cognitive Services
`user_impersonation` permission with admin consent and that
`entra_scope` is `https://cognitiveservices.azure.com/.default`.

The error in the chat pane depends on your connection:

* **LLM gateway**: "Your organization's gateway didn't allow this request (HTTP 401)."
* **Foundry**: "Your organization's Foundry setup didn't allow this request (HTTP 401)."
* **Vertex AI with `gcp_base_url`**: "Your organization's Vertex gateway didn't allow this request (HTTP 401)."
* **Other connections**: "Authentication failed. Please sign out and sign back in."

For the first three connection types, the error then says to try again and
to contact the administrator. Where a new sign-in can bring a new token or
key, such as with Microsoft Entra ID or Google sign-in, it also suggests
signing out and back in. In Outlook, a sentence about which models Outlook
needs can replace the try-again sentence.

To see the gateway's or provider's own message, select Copy error details,
or the copy icon, next to the error, and read the text under `Raw error`.

Signing out deletes saved Outlook conversations, and it doesn't fix a 401
while the connection details and the sign-in stay the same. Work through the
checks at the start of this section first, even if the error says to sign
out. Signing out and back in helps in cases such as these:

* **New connection details**: your IT team issued a new token, key, or URL that a bootstrap endpoint can't apply for you.
* **Google sign-in with `gcp_base_url`**: the gateway's policy allows the user, and the error continues. A new sign-in gets a new Google token.
* **Microsoft Entra ID sign-in**: the checks find nothing wrong, and the error continues. The add-in renews this sign-in silently, and it might no longer be able to. After signing out, select Authorize access if it appears, then select Continue on the form for your connection type.

For the steps to log out and sign in again, see
[Change or update your gateway connection](#change-or-update-your-gateway-connection).

In Outlook, if the model menu is missing or these checks don't explain the
error, see
[Outlook messages fail or the model menu is missing](#outlook-messages-fail-or-the-model-menu-is-missing).

### 403 Forbidden or "Access denied"

The token is valid but lacks the right permissions. For Bedrock, verify that
the IAM role has the `bedrock:InvokeModel` permission. For Vertex AI, verify
that your Google account has the Vertex AI User role on the project. For
gateways, check the token's scope with your IT admin, including which models
it may call. For Foundry, check the resource's networking rules, and confirm
that the key belongs to the right resource. For keyless Foundry sign-in,
confirm that the user holds the Cognitive Services User role on the resource.
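
For Bedrock, a quick read of the role's policy JSON can show whether the
action is granted at all. This is a rough sketch, not a full IAM evaluation:
it ignores `Resource`, `Condition`, `NotAction`, and organization-level
policies. The helper names and the sample policy are hypothetical, and
checking the streaming action as well is an assumption.

```python
from fnmatch import fnmatchcase


def as_list(value):
    """IAM accepts a single value or a list in these fields."""
    return value if isinstance(value, list) else [value]


def allows(policy, action):
    """Hypothetical helper: True if a statement allows the action and none denies it."""
    allowed = False
    for statement in as_list(policy.get("Statement", [])):
        patterns = as_list(statement.get("Action", []))
        # IAM action names are case-insensitive and can use wildcards.
        if any(fnmatchcase(action.lower(), p.lower()) for p in patterns):
            if statement["Effect"] == "Deny":
                return False  # an explicit deny overrides any allow
            allowed = True
    return allowed


# Hypothetical policy, for illustration only.
policy = {
    "Version": "2012-10-17",
    "Statement": [
        {"Effect": "Allow", "Action": "bedrock:InvokeModel", "Resource": "*"}
    ],
}

print(allows(policy, "bedrock:InvokeModel"))  # True
# Assumption: streaming calls also need this action.
print(allows(policy, "bedrock:InvokeModelWithResponseStream"))  # False
```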

In Outlook, if the model menu is missing or these checks don't explain the
error, see
[Outlook messages fail or the model menu is missing](#outlook-messages-fail-or-the-model-menu-is-missing).

### 404 Not found

The add-in could not reach the expected API path. For gateways, verify that
the URL is the base URL, such as `https://litellm.example.com:4000`.
Don't include `/v1/messages` in the URL field. With
`gateway_api_format: anthropic`, the gateway must also answer
`GET /v1/models`. If that call fails, sign-in stops with an error.
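
A minimal sketch of this check trims an API path from the URL and builds the
model-list address to test. The `base_url` helper is hypothetical.

```python
API_SUFFIXES = ("/v1/messages",)


def base_url(entered):
    """Hypothetical helper: strip a trailing slash and API path from a gateway URL."""
    url = entered.strip().rstrip("/")
    for suffix in API_SUFFIXES:
        if url.endswith(suffix):
            return url[: -len(suffix)]
    return url


entered = "https://litellm.example.com:4000/v1/messages"
print(base_url(entered))  # https://litellm.example.com:4000
print(base_url(entered) + "/v1/models")  # https://litellm.example.com:4000/v1/models
```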

In Outlook, if the error says that a model isn't available, the model menu
is missing, or these checks don't explain the error, see
[Outlook messages fail or the model menu is missing](#outlook-messages-fail-or-the-model-menu-is-missing).

### 500 or other server errors

The gateway or cloud provider encountered an internal error. Check your
gateway logs for upstream provider errors, for example with
`docker logs litellm` for LiteLLM. Try the request again, and contact your IT
admin if the issue persists.

### "This model requires a data retention setting"

The provider refused the selected model because of your account's data
retention setting. Amazon Bedrock calls this setting the data retention
mode, and Vertex AI calls it data sharing. Choose another model in the
model menu, or change the setting with your provider.

### "Enter model name" screen or "No Claude model" error

The add-in could not find Claude models when it connected. On a gateway,
sign-in usually stops at an "Enter model name" screen. On Bedrock, Vertex
AI, or Foundry direct, the connection error usually starts with "No Claude
model" or "Model unavailable". Check the cause for your connection path.

* **Gateway with `gateway_api_format: anthropic`**: the gateway's
  `GET /v1/models` response lists no Claude models, or test requests to the
  models that it lists failed. In both cases, the screen says that it could
  not retrieve the model list. If the list has no Claude models, your IT
  team can correct it or give you a model ID to enter. If it has Claude
  models, your IT team needs to correct the list or allow your token to call
  those models. Entering an ID yourself usually doesn't help then, because
  the add-in replaces an ID that isn't on the list.
* **Gateway with `gateway_api_format: bedrock` or `vertex`**: none of the
  built-in models responded to the add-in's test requests. Confirm with your
  IT team that the gateway routes to a region or project with Claude models
  enabled.
* **Bedrock or Vertex AI direct**: confirm that at least one Claude model,
  Claude Sonnet 4.5 or later, is enabled in your account and region.
* **Foundry direct**: confirm that at least one Claude model is deployed in
  the resource's Model catalog under its default deployment name, such as
  `claude-opus-4-8`.
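
For an `anthropic` format gateway, the screen looks the same in both cases, so
the saved `GET /v1/models` response can tell them apart. This sketch assumes
that the response has a `data` array of objects with an `id` field and that a
Claude model has `claude` in its ID. The helper names and sample IDs are
hypothetical.

```python
import json


def claude_ids(body):
    """Return the listed IDs that look like Claude models."""
    # Assumption: the response shape is {"data": [{"id": ...}, ...]}.
    models = json.loads(body).get("data", [])
    return [m["id"] for m in models if "claude" in m["id"].lower()]


def next_step(body):
    """Hypothetical helper: pick the fix that matches the model list."""
    if not claude_ids(body):
        return "correct the list, or give users a model ID to enter"
    return "correct the list, or allow the token to call the listed models"


# Hypothetical response that lists only an alias without "claude" in it.
print(next_step('{"data": [{"id": "team-default"}]}'))
```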

A successful connection doesn't mean that Outlook will work: a model that Outlook
doesn't support, such as Claude Sonnet 4.6, is enough to connect. If you use Outlook
and enter a model ID, enter the ID of a model that Outlook supports and your
gateway serves. The example that Outlook shows on the "Enter model name"
screen is a supported model.

If the add-in connects and Outlook has no model menu or its messages fail, see
[Outlook messages fail or the model menu is missing](#outlook-messages-fail-or-the-model-menu-is-missing).

### Outlook messages fail or the model menu is missing

In Outlook, messages fail, the model menu at the bottom of the chat pane
doesn't appear, or both.

Outlook supports fewer models than Excel, PowerPoint, and Word. It needs a
Claude Opus model at version 4.7 or later, or a Claude Sonnet model at
version 5 or later. A newer model in another family doesn't meet this
requirement. A connection that works in the other apps can therefore fail in
Outlook.

To see what failed, select Copy error details, or the copy icon, next to the
error, and paste the result into a text editor. The `status` line shows the
HTTP status, the `model` line shows the model ID that Outlook sent, and the
text under `Raw error` shows what your gateway or cloud provider said. If
you don't manage the connection, send this text and a link to this section
to your IT team.

On Foundry direct, and on an LLM gateway that uses the default
`gateway_api_format: anthropic`, Outlook shows no model menu when the
connection offers no model under an ID that Outlook accepts. A supported
model isn't enough if its ID is a gateway alias that doesn't include its
Anthropic model ID, or a Foundry deployment name other than the default.
With no accepted ID to offer, Outlook usually sends each message to
`claude-opus-4-7`. If your gateway or Foundry resource serves Claude Opus 4.7
under that ID, messages work without the menu. If it refuses that ID, the
error in the chat pane depends on the HTTP status it returns.

| Status | Error in the chat pane |
| - | - |
| 400 | Starts with "Something went wrong with your request." |
| 401 | Starts with "Your organization's gateway didn't allow this request (HTTP 401)." or "Your organization's Foundry setup didn't allow this request (HTTP 401)." Some gateways return this status when a key or team isn't allowed to call the model. Logging out doesn't help then, and it deletes saved Outlook conversations. |
| 403 | Starts with "Access denied." On a gateway, the gateway's own message can follow. |
| 404 | Names the model and says that it "isn't available in your organization's Claude setup. Ask your administrator to enable it." |

Other statuses, and some gateway messages, show other errors.

Outlook can add this sentence to the 400, 401, and 403 errors in the table:
"If this keeps happening, tell your administrator that Claude for Outlook
needs Opus 4.7 or later, or Sonnet 5 or later." All four errors in the table
can also have a Learn more link, which opens
[Model availability](/docs/office-agents/outlook#model-availability).

The sentence or the link means that Outlook has a list of model IDs for the
connection and accepts none of them. The list holds the Claude models that
your gateway lists or the ID entered on the "Enter model name" screen. On
Foundry direct, it holds the deployments that have a default name. This can
happen even if you serve a supported model, because Outlook reads the model
family and version from the ID. An error without the sentence or the link can
have the same cause.

If your gateway or Foundry resource doesn't serve the ID on the `model` line,
or doesn't allow the user's token to call it, follow the steps for your
connection path. Those steps can also bring back the model menu when messages
work without it.

On Foundry direct and on gateways that use the `anthropic` format, the menu
can also appear while the selected model fails. The errors then start the
same way, without the added sentence or the Learn more link. If the menu
holds more than one model, the 404 error ends with "or choose another in the
model menu." Choose another model in the menu.

On Foundry direct, the menu shows what the add-in found when the user signed
in, so a deployment removed since then stays in it until the user signs in
again.

#### Fix a gateway that uses the `anthropic` format

These steps are for your IT team.

**1. Choose a model ID that Outlook accepts**

Serve Claude Opus 4.7 as `claude-opus-4-7`, as in the
[LiteLLM examples](#example-gateway-configuration-with-litellm), or
another supported model under its Anthropic model ID, such as
`claude-opus-5`. If your gateway uses its own alias, the alias must
include the whole Anthropic model ID of the supported model that it routes
to, such as `prod-claude-opus-4-8` or `claude-sonnet-5-eu`. Outlook reads
the model family and version from the ID, so keep both in the alias and
write the version with hyphens.
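
To screen aliases before you publish them, the naming rule can be sketched as
a pattern match. The regular expression and function name are assumptions
that approximate the rule on this page, not the add-in's own matching code.

```python
import re

# Assumed pattern: family, major version, and an optional hyphenated minor
# version. The lookahead rejects dotted versions and keeps a date suffix from
# being read as the minor version.
MODEL_ID = re.compile(r"claude-(opus|sonnet)-(\d+)(?:-(\d{1,2}))?(?![.\d])")
MINIMUM = {"opus": (4, 7), "sonnet": (5, 0)}


def likely_accepted(alias):
    """Hypothetical helper: True if the alias names a model Outlook supports."""
    match = MODEL_ID.search(alias)
    if not match:
        return False
    family, major, minor = match.groups()
    return (int(major), int(minor or 0)) >= MINIMUM[family]


print(likely_accepted("prod-claude-opus-4-8"))  # True
print(likely_accepted("claude-sonnet-5-eu"))  # True
print(likely_accepted("claude-sonnet-4-6"))  # False: version too old
print(likely_accepted("claude-opus-4.8"))  # False: version not hyphenated
```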

**2. Serve and list the model**

Add the model to the gateway under that ID, and list the ID in the
response to `GET /v1/models` for your users' tokens. Outlook doesn't add a
model ID to its model menu when the ID appears only in the
`available_models` key in your manifest or bootstrap response.

If `GET /v1/models` fails, fix that first, because sign-in stops with an
error. If it succeeds but can't include any Claude models, serve Claude
Opus 4.7 as `claude-opus-4-7` if you can. For a user who is already signed
in, Outlook then usually sends messages to that ID, and they work without
the model menu and without a log-out. A user who signs in later has to
enter that ID on the "Enter model name" screen, so give it to them.

If you can't serve that ID, serve another supported model under its exact
Anthropic model ID and give that ID to users who sign in later. For users
who are already signed in, follow the steps after "Reopen the Claude pane".

**3. Allow your users' tokens to call the model**

If the gateway limits each key or team to a list of models, add the
model ID to that list.
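
One way to confirm the change is to send a one-token request with a user's
token and read the status. This is a minimal sketch: `probe_model` is a
hypothetical name, and it assumes that the gateway accepts the token in an
`x-api-key` header. Use an `Authorization` header instead if your gateway
expects one.

```python
import json
import urllib.error
import urllib.request


def probe_model(base_url, token, model_id):
    """Hypothetical helper: return (HTTP status, error text) for a tiny request."""
    body = json.dumps({
        "model": model_id,
        "max_tokens": 1,
        "messages": [{"role": "user", "content": "ping"}],
    }).encode()
    request = urllib.request.Request(
        base_url.rstrip("/") + "/v1/messages",
        data=body,
        headers={
            "content-type": "application/json",
            "anthropic-version": "2026-10-21",
            "x-api-key": token,  # assumption: the gateway reads this header
        },
        method="POST",
    )
    try:
        with urllib.request.urlopen(request, timeout=30) as response:
            return response.status, ""
    except urllib.error.HTTPError as error:
        # Keep the gateway's own message.
        return error.code, error.read().decode("utf-8", "replace")
```

A 401 or 403 from
`probe_model("https://litellm.example.com:4000", token, "claude-opus-4-7")`
suggests that the key or team still can't call the model.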

**4. Reopen the Claude pane**

Check that `GET /v1/models` answers a user's token successfully within
5 seconds, because the model menu needs that answer. Then ask each Outlook
user to close the Claude pane, select an email, and select the
[Claude button](/docs/office-agents/outlook#install-for-yourself) again. The
add-in reads the gateway's model list each time the pane loads, so a
change to that list doesn't need a log-out. If the gateway now lists the
model and the menu still doesn't appear, ask the user to restart Outlook,
or to reload the page in Outlook on the web.
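
The 5-second check can be sketched as a timed request. The function name is
hypothetical, and the sketch assumes an `x-api-key` header and a response with
a `data` array of objects that have an `id` field.

```python
import json
import time
import urllib.request


def check_model_list(base_url, token, model_id, limit=5.0):
    """Hypothetical helper: time GET /v1/models and look for a model ID."""
    request = urllib.request.Request(
        base_url.rstrip("/") + "/v1/models",
        headers={
            "anthropic-version": "2026-10-21",
            "x-api-key": token,  # assumption: the gateway reads this header
        },
    )
    start = time.monotonic()
    # The timeout covers each socket operation, so measure the total as well.
    with urllib.request.urlopen(request, timeout=limit) as response:
        body = json.load(response)
    elapsed = time.monotonic() - start
    ids = [model["id"] for model in body.get("data", [])]  # assumed shape
    return {"in_time": elapsed <= limit, "listed": model_id in ids}
```

Run it with a user's token from a network like theirs, because both the list
and the response time can differ from what an admin token sees. An HTTP error
or a timeout raises an exception.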

If `GET /v1/models` can't include any Claude models and you can't serve the ID
on the `model` line of a user's failed message, that user has to enter a model
ID, which takes a new sign-in. Use these steps only in that case.

**1. Confirm the model ID**

Confirm that the gateway serves a model that Outlook supports under that
model's exact Anthropic model ID, such as Claude Opus 5 as
`claude-opus-5`. The add-in doesn't test that ID at sign-in, so a wrong ID
shows up only when a message fails.

**2. Tell the user what logging out deletes**

Tell the user that logging out deletes their saved Outlook conversations,
their writing style, and what Claude has learned about their writing, as
described in
[Change or update your gateway connection](#change-or-update-your-gateway-connection).

**3. Ask the user to log out and sign in again**

Ask them to log out, sign in again, and enter that ID on the "Enter model
name" screen.

#### Fix a Foundry direct connection

These steps are for your IT team.

**1. Deploy a supported model under its default name**

In Microsoft Foundry, deploy a supported model and keep its default
deployment name, which is one of the following:

* `claude-opus-4-7`
* `claude-opus-4-8`
* `claude-opus-5`
* `claude-opus-5-5`
* `claude-sonnet-5`
* `claude-sonnet-5-5`

See
[Claude in Microsoft Foundry](https://platform.claude.com/docs/en/build-with-claude/claude-in-microsoft-foundry)
for where each model is hosted. Outlook ignores a deployment with any
other name, even if the `available_models` key in your manifest or
bootstrap response lists it. A deployment's name can't be changed, so if
yours has a custom name, create a new deployment.
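
To see which of your deployments Outlook can use, compare their names with
the default names. This is a minimal sketch: the helper and the sample
deployment names are hypothetical, and it assumes an exact name match.

```python
DEFAULT_NAMES = {
    "claude-opus-4-7",
    "claude-opus-4-8",
    "claude-opus-5",
    "claude-opus-5-5",
    "claude-sonnet-5",
    "claude-sonnet-5-5",
}


def split_deployments(names):
    """Hypothetical helper: return (usable, ignored) deployment names."""
    # Assumption: a name counts only if it matches a default name exactly.
    usable = sorted(name for name in names if name in DEFAULT_NAMES)
    ignored = sorted(name for name in names if name not in DEFAULT_NAMES)
    return usable, ignored


# Hypothetical deployment names copied from a Foundry resource.
usable, ignored = split_deployments(["prod-opus", "claude-opus-4-8"])
print(usable)  # ['claude-opus-4-8']
print(ignored)  # ['prod-opus']
```

If `usable` is empty, create a new deployment under one of the default names.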

**2. Sign in again**

The add-in checks which models are deployed only when it connects. Ask
each Outlook user to send a message first, choosing another model if the
menu appears. If the message goes through and they don't need the menu, they
can skip this step. Anyone else needs a new sign-in. Logging out deletes their
saved Outlook conversations, their writing style, and what Claude has
learned about their writing, so tell them that first. Then ask them to log
out and sign in again, as described in
[Change or update your gateway connection](#change-or-update-your-gateway-connection).

#### Fix Bedrock, Vertex AI, and gateways in those formats

On Bedrock direct, Vertex AI direct, and gateways that use
`gateway_api_format: bedrock` or `vertex`, the add-in uses a built-in model
list, so Outlook shows the model menu. If the selected model fails, choose
another in the menu. If every model fails, confirm that at least one of the
models in the menu is enabled in the account or project that serves your
requests and, on a gateway, that the gateway routes that model's ID. Then
choose that model in the menu.

### A connector shows "Connection failed" or can't sign in

The add-in couldn't use the MCP server from the user's machine. To read the
error, select the + button at the bottom of the chat pane, select
Connectors, and read the error under a connector marked "Connection failed".

* **The error says "Failed to fetch", "Load failed", or "timed out"**: the
  browser gave the add-in no response. Check for each of these causes:
  * **Blocked host**: confirm that the server's host, and its authorization
    server's host, are on your [Network allowlist](#network-allowlist).
  * **Missing CORS headers**: check the
    [CORS requirements for connectors](#cors-requirements-for-connectors).
  * **`http` address**: the add-in's page uses `https`, so the browser
    blocks its requests to an address such as
    `http://tools.example.com/mcp`. Serve the MCP endpoint over `https`, and
    list the `https` address.
  * **Slow server**: "timed out" can also mean that the server took more
    than 15 seconds to answer.
* **The server works in Claude Desktop or Claude Code**: those apps don't
  enforce CORS. Check the
  [CORS requirements for connectors](#cors-requirements-for-connectors).
* **The error says the server "refused the credentials it was sent
  (HTTP 401)"**: the add-in tried to connect without a user sign-in, and the
  server answered `401`.
  * **A server in `mcp_servers`**: check that the names and values in the
    entry's `headers` are still valid on the server. If the entry has no
    `headers`, add the credential that the server expects in `headers`. If
    users should sign in to the server with OAuth, set `"discover": true` on
    its entry.
  * **A server from the Enterprise Admin Console**: check that the entries
    under "Headers" are still valid on the server. If the server needs a
    credential, set "OAuth" to "Auto-register (dynamic client registration)"
    so that members sign in, as in
    [Check which MCP servers the add-in uses](/docs/office-agents/admin-console#check-which-mcp-servers-the-add-in-uses).
    The server must then meet the
    [OAuth sign-in requirements](#oauth-sign-in-requirements).
* **The server needs no authentication but shows "Connect"**: the add-in
  offers a sign-in that the server can't complete. Once you change the
  setting, an add-in that is already running can keep showing "Connect" until
  it reloads.
  * **A server in `mcp_servers`**: set `"discover": false` on its entry. See
    [Choose whether users sign in](#choose-whether-users-sign-in).
  * **A server from the Enterprise Admin Console**: add at least one entry
    under "Headers", such as `X-Tenant-ID`, and set "OAuth" to "None". The
    server must allow that header. See
    [CORS requirements for connectors](#cors-requirements-for-connectors).
* **"Connect" ends in an error**: the error appears on the card that
  "Connect" opens, not in the list. Compare the server with the
  [OAuth sign-in requirements](#oauth-sign-in-requirements), and its
  authorization server with the
  [CORS requirements for connectors](#cors-requirements-for-connectors).
* **A server from the Enterprise Admin Console is missing from the menu**:
  check whether the add-in can use it. See
  [Check which MCP servers the add-in uses](/docs/office-agents/admin-console#check-which-mcp-servers-the-add-in-uses).
* **The connector is Microsoft 365**: see
  [Microsoft 365 connector](#microsoft-365-connector).
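
The checks for a server in `mcp_servers` can be sketched as a small lint. Each
entry holds the server address in its `url` key. The function
name, the `auth` labels, and the sample entry are hypothetical, and the lint
doesn't test CORS or the network allowlist.

```python
from urllib.parse import urlsplit


def entry_problems(entry, auth):
    """Hypothetical lint. auth is what the server needs: none, headers, or oauth."""
    problems = []
    # The address is stored under "url".
    if urlsplit(entry.get("url", "")).scheme != "https":
        problems.append("serve and list an https address")
    if auth == "headers" and not entry.get("headers"):
        problems.append("add the server's credential in headers")
    # "discover" defaults to false when the entry has headers and to true when it doesn't.
    discover = entry.get("discover", not entry.get("headers"))
    if auth == "oauth" and not discover:
        problems.append('set "discover": true')
    if auth == "none" and discover:
        problems.append('set "discover": false')
    return problems


# Hypothetical entry for a server that needs no authentication.
entry = {"url": "http://tools.example.com/mcp"}
for problem in entry_problems(entry, "none"):
    print(problem)
```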

### Streaming responses fail or hang

Verify that your gateway supports Server-Sent Events (SSE) pass-through.
Some proxy configurations strip or buffer SSE connections, which
prevents streaming responses from reaching the add-in.
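
One way to spot this is to record when each SSE `data:` line arrives. This
sketch assumes an `anthropic` format gateway that accepts an `x-api-key`
header. The function names and the 10% threshold are hypothetical, so treat
the verdict as a hint.

```python
import json
import time
import urllib.request


def event_times(base_url, token, model_id):
    """Return the seconds from request start to each SSE data line."""
    body = json.dumps({
        "model": model_id,
        "max_tokens": 300,
        "stream": True,
        "messages": [{"role": "user", "content": "Count from 1 to 100."}],
    }).encode()
    request = urllib.request.Request(
        base_url.rstrip("/") + "/v1/messages",
        data=body,
        headers={
            "content-type": "application/json",
            "anthropic-version": "2026-10-21",
            "x-api-key": token,  # assumption: the gateway reads this header
        },
        method="POST",
    )
    start = time.monotonic()
    times = []
    with urllib.request.urlopen(request, timeout=60) as response:
        for line in response:
            if line.startswith(b"data:"):
                times.append(time.monotonic() - start)
    return times


def verdict(times):
    """Hypothetical heuristic for the arrival pattern."""
    if not times:
        return "stripped"  # no SSE data lines came through
    # Assumed threshold: all events landed in the last 10% of the wait.
    if times[-1] - times[0] < 0.1 * times[-1]:
        return "buffered"
    return "streaming"
```

Run `verdict(event_times(...))` through the proxy and, if you can, directly
against the gateway. A different result points to the proxy.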

### A feature I expected is not available

Dictation, working across apps, and icon search in PowerPoint aren't
available through third-party platforms, and connectors are limited to the
MCP servers your admin configures. If you need these, ask your admin about
signing in with a Claude account instead. Web search and code execution
depend on where your gateway or cloud provider sends requests; see
[Differences from signing in with a Claude account](#differences-from-signing-in-with-a-claude-account).