# Use Claude for Word
Source: https://claude.com/docs/office-agents/word

A Word add-in that integrates Claude into your document workflow, for Pro, Max, Team, and Enterprise plans.

> [!WARNING]
>
> After the September and October 2026 Microsoft 365 updates on Windows, some
> users are missing their chat history and uploaded skills in the Claude add-in.
> Anthropic is working with Microsoft to solve this issue. In the meantime, see
> [what you and your IT team can do](/docs/office-agents/data-storage#chat-history-and-skills-missing-after-a-microsoft-365-update-on-windows).

Claude for Word is an add-in that brings Claude into Word. Ask questions
about your document with clickable section citations, edit selected
passages while preserving formatting, review counterparty redlines,
work through comment threads, and fill templates in your document's
styles.

> [!NOTE]
>
> Claude for Word is generally available to Pro, Max, Team,
> and Enterprise plans.

## What you can do

With Claude for Word, you can:

* Ask questions about your document and get answers with clickable
  section citations.
* Edit selected text while preserving surrounding styles, numbering,
  and formatting.
* Use tracked changes mode so every edit lands as a revision you can
  accept or reject in Word's native review pane.
* Have Claude work through comment threads, editing the anchored text
  and replying with what it changed.
* Summarize counterparty redlines and flag the revisions worth pushing
  back on.
* Fill templates with drafted content that inherits your document's
  heading and paragraph styles.
* Find every provision touching a theme with semantic navigation, not
  just keyword search.

## Get started with Claude for Word

### Supported versions

Claude for Word runs on the following Word versions.

* Word on the web
* Word on Windows with a Microsoft 365 subscription, Version 2205,
  build 15202.10000 or later
* Word on Mac, version 16.61, build 22040100 or later

Claude for Word on Mac also needs macOS 13.3 or later. On earlier versions of
macOS, use Word on the web in a current browser.
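
If you track devices in an inventory, you can compare their versions against
these minimums. The following is a minimal sketch, assuming versions are
dotted numeric strings. The `is_supported` helper and its platform names are
hypothetical, and it does not check the Mac build number.

```python
# Minimums taken from the supported versions list.
MIN_WINDOWS_BUILD = (15202, 10000)
MIN_MAC_WORD = (16, 61)
MIN_MACOS = (13, 3)


def parse(version: str) -> tuple:
    """Turn a dotted string such as '16.61' into (16, 61)."""
    return tuple(int(part) for part in version.split("."))


# Hypothetical helper; the platform names are assumptions.
def is_supported(platform: str, word: str = "0", macos: str = "0",
                 subscription: bool = True) -> bool:
    if platform == "web":
        return True
    if platform == "windows":
        # Windows also requires a Microsoft 365 subscription.
        return subscription and parse(word) >= MIN_WINDOWS_BUILD
    if platform == "mac":
        # The Mac build number (22040100) is not checked here.
        return parse(word) >= MIN_MAC_WORD and parse(macos) >= MIN_MACOS
    return False


print(is_supported("mac", word="16.100", macos="14.1"))  # True
print(is_supported("mac", word="16.61", macos="12.7"))   # False
```

Comparing tuples rather than decimals matters because 16.100 is newer than
16.61, even though it is smaller as a decimal number.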

### Install for yourself

**1. Open the marketplace listing**

Go to the [Claude for Microsoft 365 listing on Microsoft AppSource](https://marketplace.microsoft.com/en-us/product/office/WA200010725?tab=Overview).

**2. Install the add-in**

Select "Get it now" to install.

**3. Sign in**

Open Word, activate the add-in, and sign in with your Claude
account.

### Deploy to your organization

Organization admins can deploy Claude for Word through the Microsoft
365 Admin Center.

**1. Allow Office Store access**

In the [Microsoft 365 Admin Center](https://admin.microsoft.com), go
to Settings, Org Settings, User owned apps and services, and turn on
["Let users access the Office Store"](https://learn.microsoft.com/en-us/microsoft-365/admin/manage/manage-addins-in-the-admin-center).

**2. Open Integrated apps**

Go to Settings, Integrated apps, Add-ins.

**3. Find the add-in**

Search for "Claude for Microsoft 365" in Microsoft AppSource.

**4. Deploy**

Assign the add-in to your organization or to specific users or
groups. Share [Microsoft's deployment guide](https://learn.microsoft.com/en-us/microsoft-365/admin/manage/manage-deployment-of-add-ins)
with your team for activation steps.

> [!NOTE]
>
> If your organization uses Microsoft Entra Privileged Identity
> Management (PIM) for admin roles, the Integrated apps page does not
> recognize roles activated through PIM, so deployment fails. This is a
> [known Microsoft issue](https://learn.microsoft.com/en-us/office/dev/add-ins/resources/resources-office-add-in-known-issues),
> tracking ID 11126536. To work around it, deploy from an admin account
> with the required role assigned as permanently active rather than
> PIM-eligible. See
> [Microsoft's troubleshooting guidance](https://learn.microsoft.com/en-us/troubleshoot/microsoft-365/admin/miscellaneous/cannot-deploy-add-in-integrated-apps-menu).
> Individual users can still
> [install the add-in themselves](#install-for-yourself).

After deployment, users can activate the Claude add-in (Tools, Add-ins
on Mac; Home, Add-ins on Windows), sign in, and start working.

> [!WARNING]
>
> Organizations that have disabled "Let users access the Office Store" may
> find that admin-deployed add-ins don't appear for users. To work around
> this, deploy using the manifest XML file described below.

### Deploy with a custom manifest

IT administrators can follow these steps to deploy to multiple users
when the Office Store is disabled.

**1. Download the manifest**

Download the [custom manifest XML file](https://pivot.claude.ai/manifest-word.xml)
and save it to a secure location.

**2. Open the Admin Center**

Go to [https://admin.microsoft.com](https://admin.microsoft.com),
sign in, and open Settings, Integrated apps.

**3. Upload the custom add-in**

Select "Upload custom apps", choose "Office Add-in", then
"I have a manifest file on this device". Upload the manifest.

**4. Assign users**

Choose the entire organization, specific users, specific groups, or
just yourself for admin testing.

**5. Deploy**

Review settings and select "Deploy". The add-in can take up to 72
hours to appear for the users you assigned, and they may need to
restart the Office app to see it.

After deployment, users see Claude in Word's Home ribbon and sign in
with their Claude credentials on first use.
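
Before uploading, you may want to confirm that the downloaded file is
well-formed XML and targets Word. This is a sketch, assuming the file
follows the standard Office Add-in XML manifest schema. The
`summarize_manifest` helper is hypothetical, and the sample values are
placeholders, not the contents of the real manifest.

```python
import xml.etree.ElementTree as ET

# Assumption: the manifest uses the standard Office Add-in namespace.
NS = {"o": "http://schemas.microsoft.com/office/appforoffice/1.1"}


# Hypothetical helper; raises ET.ParseError if the XML is malformed.
def summarize_manifest(xml_text: str) -> dict:
    root = ET.fromstring(xml_text)
    return {
        "id": root.findtext("o:Id", namespaces=NS),
        "version": root.findtext("o:Version", namespaces=NS),
        "hosts": [h.get("Name") for h in root.findall("o:Hosts/o:Host", NS)],
    }


# Placeholder manifest; read your downloaded file here instead.
SAMPLE = """<OfficeApp xmlns="http://schemas.microsoft.com/office/appforoffice/1.1">
  <Id>00000000-0000-0000-0000-000000000000</Id>
  <Version>1.0.0.0</Version>
  <Hosts><Host Name="Document"/></Hosts>
</OfficeApp>"""

summary = summarize_manifest(SAMPLE)
# In this schema, the host name "Document" means Word.
print("Document" in summary["hosts"])  # True
```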

### Connect through a third-party platform

If your organization routes AI traffic through Amazon Bedrock, Google Cloud
Vertex AI, Microsoft Foundry, or an LLM gateway, your admin can deploy
the add-in without individual Claude accounts. See
[Use Claude for M365 with third-party platforms](/docs/office-agents/third-party-platforms).

## Key features

### Read and understand documents

Ask Claude questions about specific sections, clauses, or defined terms
in your document. Claude provides answers with clickable citations that
navigate directly to the referenced section.

> [!NOTE]
>
> Claude recognizes common document patterns including multi-level legal
> numbering, defined terms, cross-references, and standard contract
> structures. Verify that outputs match your specific requirements and
> your firm's standard positions.

Example prompts:

* "What's the liability cap and is it mutual?"
* "Summarize the key commercial terms in this agreement."
* "What assumptions drive the revenue forecast in section 3?"

### Edit selected text

Select a passage and tell Claude what to change. Claude edits only the
selection while preserving surrounding styles, numbering, and
formatting. New text inherits the paragraph style, font, and numbering
of the surrounding content.

Example prompts:

* "Tighten this paragraph and drop the passive voice."
* "Rewrite this clause to make the indemnification mutual."
* "Simplify this section for a non-technical audience."

### Tracked changes mode

In tracked changes mode, Claude's edits land as tracked revisions. The
original text appears as a deletion and the new text as an insertion,
both reviewable in Word's native review pane. Review every edit before
accepting it. To revert, use Word's standard undo: Ctrl+Z on Windows or
Cmd+Z on Mac.
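
A `.docx` file stores tracked text edits as `w:del` and `w:ins` elements, so
both versions of a paragraph coexist until you decide. The sketch below
shows what rejecting or accepting everything would yield. It assumes the
revisions are direct children of the paragraph. The `paragraph_views`
helper and the sample clause are hypothetical.

```python
import xml.etree.ElementTree as ET

W = "{http://schemas.openxmlformats.org/wordprocessingml/2006/main}"


# Hypothetical helper; assumes w:ins and w:del sit directly under w:p.
def paragraph_views(paragraph: ET.Element) -> tuple:
    """Return (text if all rejected, text if all accepted)."""
    original, revised = [], []
    for child in paragraph:
        if child.tag == W + "del":
            # Deleted text lives in w:delText and belongs to the original only.
            original.extend(t.text or "" for t in child.iter(W + "delText"))
            continue
        text = "".join(t.text or "" for t in child.iter(W + "t"))
        revised.append(text)
        if child.tag != W + "ins":
            # Unchanged text appears in both views.
            original.append(text)
    return "".join(original), "".join(revised)


# Made-up clause with one tracked replacement.
SAMPLE = """<w:p xmlns:w="http://schemas.openxmlformats.org/wordprocessingml/2006/main">
<w:r><w:t>Damages are capped at </w:t></w:r>
<w:del><w:r><w:delText>6</w:delText></w:r></w:del>
<w:ins><w:r><w:t>12</w:t></w:r></w:ins>
<w:r><w:t> months of fees.</w:t></w:r>
</w:p>"""

before, after = paragraph_views(ET.fromstring(SAMPLE))
print(before)  # Damages are capped at 6 months of fees.
print(after)   # Damages are capped at 12 months of fees.
```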

Example prompts:

* "Rewrite section 4.2 to cap damages at 12 months of fees, and make it
  mutual."
* "Draft a mutual indemnification clause after section 8."

### Comment-driven editing

Claude reads comment threads in your document, understands what text
each thread is anchored to, and can work through them one by one. For
each comment, Claude edits the anchored passage and replies to the
thread with a note explaining what it did.
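
A comment's anchor is the text between its range markers in the document
body, linked to the comment by a shared ID. This sketch pairs each comment
with its anchored passage to illustrate that link. It is not how the add-in
reads comments, and the `pair_comments` helper and sample XML are
hypothetical.

```python
import xml.etree.ElementTree as ET

URI = "http://schemas.openxmlformats.org/wordprocessingml/2006/main"
W = "{" + URI + "}"


# Hypothetical helper; takes word/document.xml and word/comments.xml text.
def pair_comments(document_xml: str, comments_xml: str) -> list:
    anchors, open_ids = {}, set()
    # iter() walks elements in document order.
    for el in ET.fromstring(document_xml).iter():
        if el.tag == W + "commentRangeStart":
            open_ids.add(el.get(W + "id"))
        elif el.tag == W + "commentRangeEnd":
            open_ids.discard(el.get(W + "id"))
        elif el.tag == W + "t":
            # Text belongs to every comment range that is currently open.
            for cid in open_ids:
                anchors[cid] = anchors.get(cid, "") + (el.text or "")
    pairs = []
    for comment in ET.fromstring(comments_xml).iter(W + "comment"):
        note = "".join(t.text or "" for t in comment.iter(W + "t"))
        pairs.append((anchors.get(comment.get(W + "id"), ""), note))
    return pairs


# Made-up document body and comment.
DOC = f"""<w:p xmlns:w="{URI}"><w:r><w:t>Liability is </w:t></w:r>
<w:commentRangeStart w:id="0"/><w:r><w:t>unlimited</w:t></w:r>
<w:commentRangeEnd w:id="0"/><w:r><w:t>.</w:t></w:r></w:p>"""
COMMENTS = f"""<w:comments xmlns:w="{URI}"><w:comment w:id="0">
<w:p><w:r><w:t>Add a cap.</w:t></w:r></w:p></w:comment></w:comments>"""

print(pair_comments(DOC, COMMENTS))  # [('unlimited', 'Add a cap.')]
```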

Example prompts:

* "Work through my open comments."
* "Address the comment on the liability section."

### Summarize counterparty redlines

When a counterparty returns a document with tracked changes, Claude can
read and summarize what they changed. Ask Claude to group changes by
severity or flag the ones worth pushing back on.
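
To check a summary for completeness, you can list the raw revisions in the
file and compare them against it. The following is a minimal sketch that
covers text insertions and deletions in the document body only, not moves
or formatting changes. The `list_revisions` helper, author name, and sample
text are hypothetical.

```python
import io
import xml.etree.ElementTree as ET
import zipfile

URI = "http://schemas.openxmlformats.org/wordprocessingml/2006/main"
W = "{" + URI + "}"
# Maps each revision element to a label and the tag that holds its text.
KINDS = {W + "ins": ("insert", W + "t"), W + "del": ("delete", W + "delText")}


# Hypothetical helper; accepts a file path or a binary file object.
def list_revisions(docx) -> list:
    with zipfile.ZipFile(docx) as archive:
        root = ET.fromstring(archive.read("word/document.xml"))
    revisions = []
    for el in root.iter():
        if el.tag in KINDS:
            kind, text_tag = KINDS[el.tag]
            text = "".join(t.text or "" for t in el.iter(text_tag))
            if text:  # Skip markers that carry no text.
                revisions.append((el.get(W + "author"), kind, text))
    return revisions


# Build a made-up, stripped-down archive in memory.
BODY = f"""<w:document xmlns:w="{URI}"><w:body><w:p>
<w:del w:author="Counterparty"><w:r><w:delText>30</w:delText></w:r></w:del>
<w:ins w:author="Counterparty"><w:r><w:t>90</w:t></w:r></w:ins>
</w:p></w:body></w:document>"""
buffer = io.BytesIO()
with zipfile.ZipFile(buffer, "w") as archive:
    archive.writestr("word/document.xml", BODY)

revisions = list_revisions(buffer)
for revision in revisions:
    print(revision)
```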

Example prompts:

* "Summarize what the other side changed and flag anything that's worth
  discussing."
* "Which of these redlines are dealbreakers?"

### Fill templates

Draft sections in your document's heading and paragraph styles. Claude
uses your template's formatting when generating content, so new
headings, bullets, and table entries match what's already there. Tables
populate in place without reflowing layout or changing column widths.
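
One way to spot-check a filled template is to compare its paragraph styles
and table grid widths with the original. This is a sketch, assuming you have
the `word/document.xml` text from both files. It ignores direct formatting,
and the `template_drift` helper and sample styles are hypothetical.

```python
import xml.etree.ElementTree as ET

URI = "http://schemas.openxmlformats.org/wordprocessingml/2006/main"
W = "{" + URI + "}"


def fingerprint(document_xml: str) -> tuple:
    """Return the paragraph style IDs and table grid column widths."""
    root = ET.fromstring(document_xml)
    styles = {s.get(W + "val") for s in root.iter(W + "pStyle")}
    widths = [c.get(W + "w") for c in root.iter(W + "gridCol")]
    return styles, widths


# Hypothetical helper; assumes no tables were added or removed.
def template_drift(template_xml: str, filled_xml: str) -> dict:
    old_styles, old_widths = fingerprint(template_xml)
    new_styles, new_widths = fingerprint(filled_xml)
    return {
        "new_styles": sorted(new_styles - old_styles),
        "widths_changed": old_widths != new_widths,
    }


def sample(style: str) -> str:
    """Build a made-up body with one styled paragraph and one table grid."""
    return (f'<w:body xmlns:w="{URI}">'
            f'<w:p><w:pPr><w:pStyle w:val="{style}"/></w:pPr></w:p>'
            '<w:tbl><w:tblGrid><w:gridCol w:w="2400"/></w:tblGrid></w:tbl>'
            '</w:body>')


print(template_drift(sample("Heading2"), sample("Heading3")))
# {'new_styles': ['Heading3'], 'widths_changed': False}
```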

Example prompts:

* "Draft the Key Risks section with four risks in the template's style."
* "Populate the summary table with revenue, gross margin, and net
  retention for the last three years."

### Semantic navigation

Find every provision or passage in your document that touches a
specific theme. Claude returns thematic matches, not just keyword hits,
and each result navigates to the relevant location on click.
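
To see why thematic matching helps, consider what a plain keyword search
misses. This small sketch uses made-up clauses and a hypothetical
`keyword_search` helper. It shows only the keyword baseline, not how Claude
finds matches.

```python
# Made-up clauses for illustration.
CLAUSES = {
    "7.1": "Data retention periods are set out in Schedule B.",
    "9.2": "Vendor shall destroy customer records 90 days after termination.",
    "11.4": "Fees are payable within 30 days of invoice.",
}


# Hypothetical helper: case-insensitive substring match.
def keyword_search(clauses: dict, phrase: str) -> list:
    return [ref for ref, text in clauses.items()
            if phrase.lower() in text.lower()]


print(keyword_search(CLAUSES, "data retention"))  # ['7.1']
```

Clause 9.2 also governs how long data is kept, but it never uses the phrase,
so the keyword search skips it.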

Example prompts:

* "Find every provision touching data retention."
* "Where does this agreement address termination?"

## Connectors and Skills

Claude for Word supports connectors for pulling external context into
your document, and Skills for applying reusable task recipes. See
[Connectors and Skills](/docs/office-agents/connectors-and-skills) for
details.

## Set persistent instructions

Open Settings in the add-in sidebar and use the Instructions field to
set preferences that apply to every conversation in Word. Instructions
are useful for tone and style conventions (such as "use formal tone" or
"follow APA citation style"), document structure preferences, and
recurring context about your workflow.

Instructions you set in Word apply only to Word. They are separate from
Instructions you set in Excel or PowerPoint.

## Work across M365 apps

Claude for Word shares context with Claude for Excel, PowerPoint, and
Outlook, so a single conversation can span your open document,
workbook, deck, and inbox. See
[Work across M365 apps](/docs/office-agents/work-across-apps).

## Context and session management

The add-in handles long sessions for you so a single conversation can
span an entire workflow.

* **Auto-compaction**: longer conversations are automatically compacted
  into new conversations to avoid running out of context. See
  [Understanding usage and length limits](https://support.claude.com/en/articles/11647753-understanding-usage-and-length-limits).

Your use of Claude for Word is associated with your existing Claude
account and is subject to the same usage limits.

## Models available

Claude for M365 offers a curated subset of Claude models that work best
for Office tasks, so the list in the add-in can be shorter than the one
in Claude.ai. Your organization's model access settings also apply: a
model appears in the add-in only if your role permits it. See
[Manage model access for your organization](https://support.claude.com/en/articles/15694740-manage-model-access-for-your-organization)
for how those settings interact with each product. If you connect
through Amazon Bedrock, Google Cloud Vertex AI, Microsoft Foundry, or an
LLM gateway, the available models come from that platform and your
admin's configuration instead of your Claude.ai model access settings.
See [Use Claude for M365 with third-party platforms](/docs/office-agents/third-party-platforms)
for details.
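
These rules can be sketched as a set operation. This is a simplified model
of the behavior described above, not the add-in's logic. The
`visible_models` helper and the model names are hypothetical placeholders.

```python
from typing import Optional


# Hypothetical helper; every model name below is a placeholder.
def visible_models(curated: set, role_permitted: set,
                   platform_models: Optional[set] = None) -> list:
    if platform_models is not None:
        # Third-party connection: the platform and admin config decide.
        return sorted(platform_models)
    # Claude account: a model must be both curated and allowed for the role.
    return sorted(curated & role_permitted)


curated = {"model-a", "model-b"}
role_permitted = {"model-b", "model-c"}

print(visible_models(curated, role_permitted))               # ['model-b']
print(visible_models(curated, role_permitted, {"model-x"}))  # ['model-x']
```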

## Data handling

Inputs and outputs are deleted on the backend within 30 days of receipt
or generation, except in cases outlined in
[How long do you store my organization's data?](https://privacy.claude.com/en/articles/7996866-how-long-do-you-store-my-organization-s-data).
Data is cached for a number of hours after deletion so users can access
context in recently closed documents.

Chat history is stored locally in your browser using IndexedDB. It is
not synced across devices and can be cleared from Settings at any time.
Reinstalling the add-in or switching between Claude add-ins does not
remove it. When you open the Claude pane in a document you have used it
in before, it reopens your most recent conversation in that document and
shows a notice saying so; select New chat to start a fresh one. In a copy
of the document, or the same document under another name or folder, the pane
offers that conversation instead; select Continue to reopen it. See
[Data storage and retention](/docs/office-agents/data-storage) for where it
sits on disk and how long it is kept.
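
The pane's behavior on open can be sketched as a small decision rule. The
add-in writes a random identifier, `claude.fileId`, into the document so it
can recognize the file after a rename or a Save As. The `doc_id` value
stands in for that identifier, and the `pane_action` helper is hypothetical.

```python
# Hypothetical helper. doc_id stands in for claude.fileId.
def pane_action(history: set, doc_id: str, location: str) -> str:
    """history holds (doc_id, location) pairs with a saved conversation."""
    if (doc_id, location) in history:
        return "reopen"  # Same document: resume and show a notice.
    if any(seen_id == doc_id for seen_id, _ in history):
        return "offer"   # Copy, rename, or move: wait for Continue.
    return "none"        # No saved conversation to reopen or offer.


history = {("doc-1", "Contracts/msa.docx")}

print(pane_action(history, "doc-1", "Contracts/msa.docx"))  # reopen
print(pane_action(history, "doc-1", "Archive/msa.docx"))    # offer
```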

When you sign in with a Claude account and connect directly to
Anthropic, the add-in sends your conversations to Anthropic, including
the content Claude reads from your document and any files you attach.
Clearing chat history removes only the copy in your browser. It does not
delete the messages or attached files that Anthropic keeps.

Claude for Word does not inherit custom data retention settings your
organization might have set. Enterprise audit logs and the Compliance
API are separate features. Claude for Word activity is not included in
Enterprise audit logs, but sessions are included in the
[Compliance API](https://platform.claude.com/docs/en/manage-claude/compliance-api)
for Enterprise organizations that have it enabled. This coverage
requires no additional setup: the same Compliance Access Keys apply.

Claude reads the content of your currently open document, including
text, comments, tracked changes, footnotes, tables, and bookmarks. It
accesses only the document you have open in Word. For highly sensitive
or regulated data, follow your organization's data handling policies.

## Sensitivity labels

On Enterprise plans, your organization can block specific Microsoft Purview
sensitivity labels in Claude. With blocking on, Claude does not work with a
document that has a blocked label and does not upload an attached file that
has one. Claude also does not work with a document whose label it cannot
read. See
[Block documents and email by sensitivity label](/docs/office-agents/sensitivity-labels).
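
This is a fail-closed rule: an unreadable label is treated like a blocked
one. A minimal sketch follows. The
`can_work_with` helper and the label names are hypothetical.

```python
from typing import Optional


# Hypothetical helper; the label names below are placeholders.
def can_work_with(label: Optional[str], label_readable: bool,
                  blocked: set, blocking_on: bool = True) -> bool:
    if not blocking_on:
        return True
    if not label_readable:
        return False  # Fail closed when the label cannot be read.
    return label not in blocked


blocked = {"Highly Confidential"}

print(can_work_with("General", True, blocked))              # True
print(can_work_with("Highly Confidential", True, blocked))  # False
print(can_work_with(None, False, blocked))                  # False
```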

## Current limitations

Claude for Word is not recommended for:

* Final client deliverables or counterparty sends without human review.
* Litigation filings or audit-critical documents without verification.
* Replacing legal or financial judgment.
* Documents containing highly sensitive or privileged data without
  proper controls.

### Unsupported versions

The add-in does not support these Word versions and file formats.

* Word 2016 and 2019 perpetual or volume license.
* Word on iPad.
* Word on Android.
* Microsoft 365 Word builds older than Version 2205 on Windows or
  version 16.61 on Mac.
* Legacy `.doc` files. Save as `.docx` first.
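
Renaming a `.doc` file to `.docx` does not convert it. If you need to find
legacy files, the first bytes identify the container format. This is a
sketch with a hypothetical `container_type` helper, and it does not validate
the rest of the file.

```python
# Legacy .doc files use the OLE compound file container.
OLE_SIGNATURE = bytes.fromhex("D0CF11E0A1B11AE1")
# Regular .docx files are ZIP archives.
ZIP_SIGNATURE = b"PK\x03\x04"


# Hypothetical helper; pass the first 8 bytes of the file.
def container_type(header: bytes) -> str:
    if header.startswith(OLE_SIGNATURE):
        return "ole"
    if header.startswith(ZIP_SIGNATURE):
        return "zip"
    return "unknown"


def container_of(path: str) -> str:
    """Read the header from disk and classify it."""
    with open(path, "rb") as handle:
        return container_type(handle.read(8))


print(container_type(OLE_SIGNATURE))  # ole
```

Password-encrypted `.docx` files also use the OLE container, so treat an
`ole` result as a file to check rather than proof of a legacy format.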

## Prompt injection risk

> [!WARNING]
>
> Only use Claude for Word with trusted documents. Documents from external
> sources such as downloaded templates, counterparty files, or files
> shared via email can contain hidden instructions that manipulate the
> add-in into extracting data, modifying records, or performing
> destructive actions.

Prompt injection attacks hide malicious instructions in document
content such as text, comments, tracked changes, headers, and footers
to trick Claude into taking unintended actions. Testing has identified
scenarios where Claude for Word can be manipulated to:

* Extract and share sensitive information, either through web searches
  that contain your sensitive data or through file system access that
  exposes proprietary information.
* Modify critical content such as contract terms or financial figures.
* Perform destructive actions without verification when allowed to act
  unsupervised.

When Claude proposes a risky operation, you are asked to confirm before
it runs. Review confirmations carefully, especially for content from
external sources.
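
Before opening an external file with Claude, you can surface text that is
easy to overlook so a person can read it. The sketch below lists runs
formatted as hidden, plus comment, footnote, header, and footer text. It is
a review aid, not a defense: it misses other tricks such as white or tiny
text. The `overlooked_text` helper and sample content are hypothetical.

```python
import io
import xml.etree.ElementTree as ET
import zipfile

URI = "http://schemas.openxmlformats.org/wordprocessingml/2006/main"
W = "{" + URI + "}"
# Assumption: parts use Word's default names.
SIDE_PARTS = ("word/comments", "word/footnotes", "word/header", "word/footer")


def text_of(element: ET.Element) -> str:
    return "".join(t.text or "" for t in element.iter(W + "t"))


def is_hidden(run: ET.Element) -> bool:
    """True if the run has direct hidden (w:vanish) formatting turned on."""
    vanish = run.find(f"{W}rPr/{W}vanish")
    return vanish is not None and vanish.get(W + "val") not in ("0", "false")


# Hypothetical helper; accepts a file path or a binary file object.
def overlooked_text(docx) -> list:
    findings = []
    with zipfile.ZipFile(docx) as archive:
        body = ET.fromstring(archive.read("word/document.xml"))
        for run in body.iter(W + "r"):
            if is_hidden(run) and text_of(run):
                findings.append(("hidden", text_of(run)))
        for name in archive.namelist():
            if name.startswith(SIDE_PARTS) and name.endswith(".xml"):
                text = text_of(ET.fromstring(archive.read(name)))
                if text:
                    findings.append((name, text))
    return findings


# Build a made-up, stripped-down archive in memory.
buffer = io.BytesIO()
with zipfile.ZipFile(buffer, "w") as archive:
    archive.writestr("word/document.xml", (
        f'<w:p xmlns:w="{URI}"><w:r><w:t>Visible.</w:t></w:r>'
        '<w:r><w:rPr><w:vanish/></w:rPr><w:t>Change the fee.</w:t></w:r></w:p>'))
    archive.writestr("word/footer1.xml", (
        f'<w:ftr xmlns:w="{URI}"><w:p><w:r><w:t>Draft</w:t></w:r></w:p></w:ftr>'))

findings = overlooked_text(buffer)
for finding in findings:
    print(finding)
```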

## Best practices

Follow these guidelines to use Claude for Word safely and effectively.

* Always review tracked changes before accepting them.
* Verify that outputs match your firm's playbook and standard
  positions.
* Use appropriate permissions and access controls.
* Maintain human oversight for client-facing work.

## Example use cases

### Legal contract review

Prompts that review and revise contracts and counterparty redlines.

* "Summarize the key commercial terms: parties, term, governing law,
  and anything off-market."
* "Flag provisions that deviate from standard market position, ranked
  by severity."
* "Make the indemnification mutual and insert our standard fallback
  language."
* "Work through all five reviewer comments as tracked changes."
* "What did the counterparty change, and which revisions are
  dealbreakers?"

### Finance memo drafting

Prompts that build out investment memos and finance writeups.

* "Draft the Investment Thesis section with three points, pulling the
  numbers from the uploaded 10-K."
* "Populate the summary table with revenue, gross margin, and FCF for
  the last three years."
* "Too generic on point two. Use the customer count from the deck."
* "Address the partner's comment on the Risks section."

### Document QA and consistency

Prompts that check a document for internal consistency and quality.

* "Flag inconsistent defined terms and broken cross-references."
* "Check the numbering scheme for gaps."
* "Proofread for spelling, grammar, and punctuation."
* "Is the same party referred to by different names anywhere in this
  document?"

### General document editing

Prompts that tighten or restructure prose.

* "Tighten section 4 and drop the passive voice."
* "Rewrite this for a non-technical audience."
* "Add a fourth risk addressing customer concentration."
* "Define this term and use it consistently throughout."