# Work across M365 apps
Source: https://claude.com/docs/office-agents/work-across-apps

Let Claude read from one Microsoft 365 app and make changes in another in a single conversation.

> [!WARNING]
>
> After the September and October 2026 Microsoft 365 updates on Windows, some
> users are missing their chat history and uploaded skills in the Claude add-in.
> Anthropic is working with Microsoft to solve this issue. In the meantime, see
> [what you and your IT team can do](/docs/office-agents/data-storage#chat-history-and-skills-missing-after-a-microsoft-365-update-on-windows).

Claude can coordinate across the Excel, PowerPoint, Word, and Outlook
add-ins in your Microsoft 365 suite. Instead of switching between apps
and re-providing context each time, you can ask Claude to read from one
app and make changes in another.

> [!NOTE]
>
> Working across apps is available when you sign in with your Claude
> account directly. It is not supported when connecting through Amazon
> Bedrock, Google Cloud Vertex AI, Microsoft Foundry, or an LLM gateway.

## Requirements

Install each Claude for M365 add-in and confirm your plan before turning
on cross-app mode.

* A paid Claude plan: Pro, Max, Team, or Enterprise.
* [Claude for Excel](/docs/office-agents/excel) installed from
  Microsoft AppSource.
* [Claude for PowerPoint](/docs/office-agents/powerpoint) installed
  from Microsoft AppSource.
* [Claude for Word](/docs/office-agents/word) installed from
  Microsoft AppSource.
* [Claude for Outlook](/docs/office-agents/outlook) installed from
  Microsoft AppSource.
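
If you are rolling this out to several people, the requirements above and
the sign-in note can be read as a checklist. The following is a minimal
sketch of that checklist, not part of any Claude or Microsoft API. The
function `missing_requirements` and the sign-in labels `"claude_account"`
and `"bedrock"` are hypothetical names used for illustration.

```python
PAID_PLANS = {"Pro", "Max", "Team", "Enterprise"}
REQUIRED_ADDINS = {"Excel", "PowerPoint", "Word", "Outlook"}


# Hypothetical helper: not a real Claude or Microsoft function.
def missing_requirements(plan: str, sign_in: str, installed: set[str]) -> list[str]:
    """Return the unmet requirements; an empty list means all are met."""
    problems = []
    # "claude_account" is an assumed label for direct Claude sign-in.
    if sign_in != "claude_account":
        problems.append("sign in with your Claude account directly")
    if plan not in PAID_PLANS:
        problems.append("use a paid plan")
    # Sort so the missing add-ins are reported in a stable order.
    for app in sorted(REQUIRED_ADDINS - installed):
        problems.append(f"install Claude for {app}")
    return problems


print(missing_requirements("Team", "bedrock", {"Excel", "Word"}))
```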

## Enable cross-app mode

**1. Install each add-in**

Install Claude for Excel, PowerPoint, Word, and Outlook from
Microsoft AppSource. Open each app and activate the add-in at
least once before using cross-app features.

**2. Enable per add-in**

Open Settings in each add-in and turn on "Let Claude work across
files". The setting is on by default for Pro and Max plans and off by
default for Team and Enterprise plans. The toggle is per-device, so turn
it on in every app you want to coordinate from, on each device you use.

Once enabled, connected-app indicators appear in the sidebar when other
Excel, PowerPoint, Word, or Outlook sessions are linked.
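
The plan defaults and the per-device toggle combine roughly as sketched
here. This model assumes the setting is remembered separately for each
device and app pair; `toggle_enabled`, `overrides`, and the device names
are hypothetical and do not describe how the add-ins store settings.

```python
# Plan defaults for "Let Claude work across files".
DEFAULT_ON = {"Pro": True, "Max": True, "Team": False, "Enterprise": False}


# Hypothetical helper. Assumption: one stored value per (device, app) pair.
def toggle_enabled(
    plan: str, device: str, app: str, overrides: dict[tuple[str, str], bool]
) -> bool:
    """Use the explicit choice if one exists, otherwise the plan default."""
    return overrides.get((device, app), DEFAULT_ON[plan])


# A Team user turned the setting on only in Excel on their laptop.
overrides = {("laptop", "Excel"): True}
print(toggle_enabled("Team", "laptop", "Excel", overrides))   # True
print(toggle_enabled("Team", "laptop", "Word", overrides))    # False
print(toggle_enabled("Team", "desktop", "Excel", overrides))  # False
```

Under this assumption, turning the setting on once does not carry over to
another app or another device.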

## How it works

When you describe a task that involves multiple files or apps, Claude
coordinates automatically:

* Claude uses the Excel, PowerPoint, Word, and Outlook add-ins to read
  from and write to open files and email threads.
* Context transfers between apps automatically, so you don't need to
  copy and paste information manually.

You stay in one conversation while Claude works across the open apps.
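
One way to picture this flow is a shared context that a read step fills
and a write step consumes. The sketch below is a conceptual model only,
not Claude's implementation. The functions, the dictionary standing in for
a workbook, the list standing in for a slide, and the figures are all
hypothetical.

```python
# Hypothetical read step: copy selected values from a source file into context.
def read_into_context(
    source: dict[str, float], keys: list[str], context: dict[str, float]
) -> None:
    for key in keys:
        context[key] = source[key]


# Hypothetical write step: append one formatted line per context value.
def write_from_context(target: list[str], context: dict[str, float]) -> None:
    for key, value in context.items():
        target.append(f"{key}: {value:,.0f}")


workbook = {"Revenue": 1250000.0, "Costs": 900000.0, "Headcount": 42.0}  # made-up data
slide: list[str] = []
context: dict[str, float] = {}

read_into_context(workbook, ["Revenue", "Costs"], context)
write_from_context(slide, context)
print(slide)  # ['Revenue: 1,250,000', 'Costs: 900,000']
```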

## What you can do

### Read and write across open apps

Claude can read data from an open Excel workbook, PowerPoint
presentation, Word document, or Outlook email thread, and make changes
to them directly. For example:

* Pull numbers from an Excel model into a PowerPoint slide or a Word
  memo.
* Update a chart in PowerPoint with the latest figures from Excel.
* Read content from a presentation and use it to populate a spreadsheet.
* Summarize a Word document into PowerPoint slides.
* Draft a Word memo using data from an Excel workbook.
* Open an attached letter of intent in Word with the Outlook thread
  already loaded as context.
* Pull figures from an email thread into an open Excel model.

### Pass context between apps

Claude carries relevant context forward when working across multiple
files. If you've been building a financial model in Excel and ask Claude
to create a summary deck or draft an investment memo, Claude already
understands the model's structure and key outputs, so you don't need to
re-explain.

## Skills work across apps

Skills you've enabled in your Claude settings apply when Claude is
working in Excel, PowerPoint, Word, or Outlook during a cross-app task. If you
have a Skill that enforces your team's modeling conventions in Excel and
another that matches your slide template in PowerPoint, Claude uses each
one in the right app as it moves through the workflow.

For more on Skills, see
[Use Skills in Claude](https://support.claude.com/en/articles/12512180-use-skills-in-claude).

## Manage access as an admin

Team and Enterprise organization owners control whether members can use
cross-app mode.

**1. Open organization settings**

Go to Organization settings, Products, Office Agents.

**2. Toggle the setting**

Turn "Let Claude work across apps" on or off.

Admins can also manage member access to the Claude for Excel,
PowerPoint, Word, and Outlook add-ins through the Microsoft 365 Admin
Center.
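
For a Team or Enterprise member, several controls are in play at once.
This sketch assumes all of them must allow the feature, so any single
"off" blocks it; that precedence is an assumption, and `first_blocker` and
its parameter names are hypothetical.

```python
from typing import Optional


# Hypothetical helper. Assumption: every control must be on for access.
def first_blocker(
    m365_addin_access: bool, org_across_apps: bool, addin_across_files: bool
) -> Optional[str]:
    """Return the first control that blocks cross-app mode, or None."""
    checks = [
        (m365_addin_access, "Microsoft 365 Admin Center: add-in access"),
        (org_across_apps, "Organization settings: Let Claude work across apps"),
        (addin_across_files, "Add-in Settings: Let Claude work across files"),
    ]
    for allowed, label in checks:
        if not allowed:
            return label
    return None


print(first_blocker(True, False, True))
```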

## Data handling

Inputs and outputs are deleted from Anthropic's backend within 30 days
of receipt or generation, except in cases outlined in
[How long do you store my organization's data?](https://privacy.claude.com/en/articles/7996866-how-long-do-you-store-my-organization-s-data).
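
To see what the 30-day window means for a given message, this sketch
computes the latest expected deletion date. It assumes calendar days and
ignores the exceptions linked above; `latest_deletion_date` and the sample
date are hypothetical.

```python
from datetime import date, timedelta

RETENTION = timedelta(days=30)  # assumption: calendar days, no exceptions apply


# Hypothetical helper: pass the receipt date (input) or generation date (output).
def latest_deletion_date(received_or_generated: date) -> date:
    return received_or_generated + RETENTION


print(latest_deletion_date(date(2026, 3, 1)))  # 2026-03-31
```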

The Claude for M365 add-ins do not inherit custom data retention
settings your organization may have set, and add-in activity is not
included in Enterprise audit logs or data exports. The Compliance API is
a separate feature from Enterprise audit logs: for Enterprise
organizations with the
[Compliance API](https://platform.claude.com/docs/en/manage-claude/compliance-api)
enabled, it includes add-in sessions. This coverage requires no
additional setup, and the same Compliance Access Keys apply.

Chat history is stored locally in your browser and can be cleared from
Settings at any time. The add-ins also send your conversations to
Anthropic, including the content Claude reads from your open workbooks,
documents, presentations, email, and calendar, and any files you attach.
Clearing chat history removes only the copy in your browser. It does not
delete the messages or attached files that Anthropic keeps.
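
The distinction between the two copies can be modeled as follows. This is
a simplified sketch, and the `Conversation` class and its fields are
hypothetical stand-ins, not the add-ins' storage format.

```python
from dataclasses import dataclass, field


# Hypothetical model: two independent copies of the same conversation.
@dataclass
class Conversation:
    browser_copy: list[str] = field(default_factory=list)
    anthropic_copy: list[str] = field(default_factory=list)

    def send(self, message: str) -> None:
        # A message is stored locally and also sent to Anthropic.
        self.browser_copy.append(message)
        self.anthropic_copy.append(message)

    def clear_chat_history(self) -> None:
        # Clearing from Settings affects only the browser copy.
        self.browser_copy.clear()


chat = Conversation()
chat.send("Summarize this workbook")
chat.clear_chat_history()
print(chat.browser_copy, chat.anthropic_copy)  # [] ['Summarize this workbook']
```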

## Current limitations

* Claude can only read from and write to files that are currently open
  in Excel, PowerPoint, or Word, and the email or event currently open
  in Outlook.
* Claude cannot create, open, close, or switch files directly. The files
  and add-ins must be open with the feature turned on.
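
Taken together, these limitations can be sketched as a single check on
each action. The function `is_allowed`, its parameters, and the file names
are hypothetical; the sketch restates the rules above rather than any
internal logic.

```python
SUPPORTED_ACTIONS = {"read", "write"}  # not create, open, close, or switch


# Hypothetical helper. "ready_apps" are apps with the add-in open and the feature on.
def is_allowed(
    action: str,
    app: str,
    item: str,
    open_items: dict[str, set[str]],
    ready_apps: set[str],
) -> bool:
    if action not in SUPPORTED_ACTIONS:
        return False
    # The target must already be open in an app that is ready.
    return app in ready_apps and item in open_items.get(app, set())


open_items = {"Excel": {"model.xlsx"}, "Word": {"memo.docx"}}
ready_apps = {"Excel"}
print(is_allowed("read", "Excel", "model.xlsx", open_items, ready_apps))  # True
print(is_allowed("write", "Word", "memo.docx", open_items, ready_apps))   # False
```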

## Troubleshooting

### Claude doesn't see my open file

Make sure the add-in is activated in the app (Tools, Add-ins on Mac or
Home, Add-ins on Windows) and that "Let Claude work across files" is
turned on in the add-in's Settings.

### Changes aren't appearing in the other app

Claude works on open files in sequence. Wait for Claude to finish its
current action, then check the target file. You may need to ask Claude
to refresh or re-read the file.